# MCP Apps Working Group Charter
Source: https://modelcontextprotocol.io/community/working-groups/apps

Charter for the MCP Apps Working Group.

## Group Type

**Working Group**

## Mission Statement

The MCP Apps Working Group (WG) defines, evolves, and maintains the official extension for interactive user interfaces over MCP. The WG oversees the extension specification, SDK, reference implementations, security model, conformance work, and guidance so that apps can run safely and consistently across independent MCP hosts.

## Scope

### In Scope

* **Specification Work**: The [MCP Apps extension specification](https://github.com/modelcontextprotocol/ext-apps/tree/main/specification) and related Specification Enhancement Proposals (SEPs), covering the areas below under the `io.modelcontextprotocol/ui` namespace.
* **App Lifecycle**: How apps are declared, initialized, persisted, and torn down, including UI resource declaration and tool metadata.
* **App Interaction Model**: The interaction protocol among the user, app, and host, including bidirectional messaging and app tools.
* **Content Types and Rendering Targets**: Support for different content types and approaches such as generative UI, plus interoperability with external protocols such as [A2UI](https://a2ui.org/) and [AG-UI](https://ag-ui.com/).
* **Security Model**: The threat model, sandboxing, security policy, permissions, and auditability of UI-initiated actions.
* **SDKs and Reference Implementations**: The [`@modelcontextprotocol/ext-apps`](https://github.com/modelcontextprotocol/ext-apps) SDK, reference host, example servers, and host integration examples.
* **Conformance**: Compatibility tests, app validation, and the definition of conformance requirements for apps and hosts.
* **Cross-Cutting Coordination**: App discovery and metadata (with the Registry WG), UI in agentic flows (with the Agents Interest Group, or IG), and per-language SDK support (with the SDK WG).
* **Documentation**: API references, authoring guidance, host integration guidance, starter resources, and examples.
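
To make "UI resource declaration and tool metadata" concrete, here is a minimal sketch of a tool pointing at a declared UI resource and a host resolving that link. The `ui://` scheme, the MIME type, and the `_meta.ui.resourceUri` field are assumptions to check against the specification. The forecast names and the `resolveUi` helper are hypothetical and are not part of the SDK.

```typescript
// Assumed shapes, simplified for illustration; the specification is authoritative.
interface UiResource {
  uri: string; // assumed to use a ui:// scheme
  name: string;
  mimeType: string;
}

interface ToolDefinition {
  name: string;
  description: string;
  _meta?: { ui?: { resourceUri?: string } }; // assumed metadata location
}

// Hypothetical resource a server declares ahead of time.
const forecastView: UiResource = {
  uri: "ui://weather/forecast",
  name: "Forecast view",
  mimeType: "text/html;profile=mcp-app", // assumed MIME type
};

// Hypothetical tool that references the resource through its metadata.
const forecastTool: ToolDefinition = {
  name: "get_forecast",
  description: "Returns a forecast for a city",
  _meta: { ui: { resourceUri: forecastView.uri } },
};

// Hypothetical host-side lookup: returns the declared resource, or undefined
// when the tool has no UI link or links to an undeclared resource.
function resolveUi(
  tool: ToolDefinition,
  declared: UiResource[],
): UiResource | undefined {
  const uri = tool._meta?.ui?.resourceUri;
  if (uri === undefined || !uri.startsWith("ui://")) return undefined;
  return declared.find((resource) => resource.uri === uri);
}

console.log(resolveUi(forecastTool, [forecastView])?.name);
```

In this sketch, declaring the resource separately from the tool lets a host inspect the UI before rendering it and fall back to the tool's ordinary result when no UI resolves.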

### Out of Scope

* **Core protocol ownership**: Changes to base MCP semantics, transports, or lifecycle are proposed through the [SEP process](/community/sep-guidelines) and owned by the relevant group or Core Maintainers.
* **Host-specific product and design decisions**: Hosts control their user experience and visual design. The WG standardizes the interoperability and security contract.
* **Individual app implementations**: Apps built on the extension remain the responsibility of their authors.
* **General agent orchestration**: Agent loops and sub-agent coordination belong to the Agents IG, and task management belongs to the Tasks and Events WG. This WG covers only the interactive UI surface and its integration points.

### Related Groups

* **Agents IG**: Interactive UI within agentic flows and task lifecycles.
* **[Registry WG](/community/working-groups/registry)**: App discovery, distribution, and metadata.
* **[Security IG](/community/interest-groups/security)**: Sandboxing, permissions, and review of UI-initiated actions.
* **[SDK WG](/community/working-groups/sdk)**: SDK consistency and support outside the TypeScript reference implementation.

## Leadership

| Role | Name | Organization | GitHub | Term |
| - | - | - | - | - |
| Lead | Ido Salomon | MCP-UI | [@idosal](https://github.com/idosal) | Initial |
| Lead | Liad Yosef | MCP-UI / Ora | [@liady](https://github.com/liady) | Initial |
| Lead | Olivier Chafik | Anthropic | [@ochafik](https://github.com/ochafik) | Initial |

## Authority & Decision Rights

| Decision Type | Authority Level |
| - | - |
| Meeting logistics & scheduling | WG Leads (autonomous) |
| Proposal prioritization within WG | WG Leads (autonomous) |
| SEP triage & closure (in scope) | WG Leads (autonomous, with documented rationale) |
| Technical design within scope | WG consensus |
| Spec changes (additive) | WG consensus → Core Maintainer approval |
| Spec changes (breaking/fundamental) | WG consensus → Core Maintainer approval + wider review |
| Scope expansion | Core Maintainer approval required |
| WG Member approval | WG Member sponsors |

## Membership

| Name | Organization | GitHub | Discord | Level |
| - | - | - | - | - |
| Ido Salomon | MCP-UI | [@idosal](https://github.com/idosal) | | Lead |
| Liad Yosef | MCP-UI / Ora | [@liady](https://github.com/liady) | | Lead |
| Olivier Chafik | Anthropic | [@ochafik](https://github.com/ochafik) | | Lead |
| Anton Pidkuiko | Anthropic | [@antonpk1](https://github.com/antonpk1) | | WG Member |
| Max Stoiber | OpenAI | [@mstoiber-oai](https://github.com/mstoiber-oai) | | WG Member |
| Dominic Farolino | Google | [@domfarolino](https://github.com/domfarolino) | | WG Member |

## Operations

| Meeting | Frequency | Duration | Purpose |
| - | - | - | - |
| Working Session | Every three weeks (Wednesday, 08:00 Pacific) | 60 minutes | Specification review, roadmap discussion, and app/host feedback |

Meetings are published on the [MCP community calendar](https://meet.modelcontextprotocol.io/tag/mcp-apps-wg) under the `#mcp-apps-wg` tag. Agendas and notes are maintained in the public [MCP Apps Working Group agenda](https://docs.google.com/document/d/103S6IjN9D80ntbPIcK3mP_ZWdeFom2Mq8qpkpIsXRVI/edit) and linked from calendar entries.

Discord: `#mcp-apps-wg`

## Resources

* Specification and SDK: [modelcontextprotocol/ext-apps](https://github.com/modelcontextprotocol/ext-apps) (`@modelcontextprotocol/ext-apps`)
* Foundational proposal: [SEP-1865](/seps/1865-mcp-apps-interactive-user-interfaces-for-mcp)
* Guides: [MCP Apps overview](/extensions/apps/overview) and [Build an MCP App](/extensions/apps/build)
* API documentation: [apps.extensions.modelcontextprotocol.io](https://apps.extensions.modelcontextprotocol.io/)
* Work tracking: [ext-apps issues](https://github.com/modelcontextprotocol/ext-apps/issues) and [pull requests](https://github.com/modelcontextprotocol/ext-apps/pulls)

## Deliverables & Success Metrics

### Active Work Items

Live work is tracked in the ext-apps [issue tracker](https://github.com/modelcontextprotocol/ext-apps/issues) and [pull requests](https://github.com/modelcontextprotocol/ext-apps/pulls). Headline workstreams are:

| Item | Status | Target Date | Champion |
| - | - | - | - |
| Specification and SDK evolution: protocol alignment, capability negotiation, versioning, and maintenance of `@modelcontextprotocol/ext-apps` | In Progress | | [@idosal](https://github.com/idosal), [@liady](https://github.com/liady), [@ochafik](https://github.com/ochafik) |
| Address view sprawl across tools and servers (reusable and independent views) | In Progress | | [@mstoiber-oai](https://github.com/mstoiber-oai), [@idosal](https://github.com/idosal), [@liady](https://github.com/liady) |
| Formalize the security model and extend sandboxing and permissions | In Progress | | [@idosal](https://github.com/idosal) |
| Experiment with the app tools interaction model (WebMCP approach) | In Progress | | [@ochafik](https://github.com/ochafik) |
| Address dynamic resource content and non-HTML hosts | Draft | | [@liady](https://github.com/liady), [@idosal](https://github.com/idosal) |
| Conformance and cross-host interoperability: official validator, public platform tests, and compatibility reporting | In Progress | | [@idosal](https://github.com/idosal) |
| Developer experience and ecosystem adoption: reference host, authoring tools, examples, documentation, accessibility, and discovery coordination | Maintained | | [@idosal](https://github.com/idosal) |
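
As a rough illustration of the capability negotiation workstream, the sketch below shows a server choosing a UI content type from what a host advertises. Only the `io.modelcontextprotocol/ui` namespace comes from this charter. The `extensions` and `mimeTypes` fields and the MIME type string are assumptions, and `negotiateMimeType` is a hypothetical helper.

```typescript
// Namespace taken from the charter's scope section.
const UI_EXTENSION = "io.modelcontextprotocol/ui";

// Assumed capability shape; verify field names against the specification.
interface HostCapabilities {
  extensions?: Record<string, { mimeTypes?: string[] } | undefined>;
}

// Hypothetical helper: returns the first server-offered type the host supports,
// or null when the host lacks the extension or no type overlaps.
function negotiateMimeType(
  host: HostCapabilities,
  offered: string[],
): string | null {
  const supported = host.extensions?.[UI_EXTENSION]?.mimeTypes ?? [];
  return offered.find((type) => supported.includes(type)) ?? null;
}

const HTML_APP = "text/html;profile=mcp-app"; // assumed MIME type

const uiHost: HostCapabilities = {
  extensions: { [UI_EXTENSION]: { mimeTypes: [HTML_APP] } },
};
const textOnlyHost: HostCapabilities = {};

console.log(negotiateMimeType(uiHost, [HTML_APP]));
console.log(negotiateMimeType(textOnlyHost, [HTML_APP]));
```

A `null` result would signal the server to respond without a UI, so the same server can still serve hosts that do not render HTML.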

### Success Criteria

* The extension specification, SDK, reference host, and examples are actively maintained, with responsive triage of specification and SDK issues.
* MCP Apps can run unmodified across multiple major hosts.
* Conforming hosts implement the documented sandboxing, permissions, content security policy, and auditability requirements, verified by the conformance suite.
* Breaking changes are rare, documented, and preceded by an appropriate deprecation and migration path.
* MCP Apps is the standard UI layer of the agentic web.
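
The content security policy criterion is the kind of requirement a test can check mechanically. A minimal sketch takes the origins an app declares in `_meta.ui.csp`, builds a deny-by-default policy and then probes it. It uses the `connectDomains` and `resourceDomains` fields, and both functions are hypothetical rather than part of the conformance suite.

```typescript
// Two of the fields an app declares in `_meta.ui.csp`.
interface DeclaredDomains {
  connectDomains?: string[]; // origins the app may send network requests to
  resourceDomains?: string[]; // origins the app may load assets from
}

// Hypothetical builder: anything not declared is denied.
function buildCsp(declared: DeclaredDomains): string {
  // Reducing each entry to its URL origin drops paths and throws on invalid URLs.
  const sources = (entries: string[] = []): string =>
    entries.length > 0
      ? entries.map((entry) => new URL(entry).origin).join(" ")
      : "'none'";
  const assets = sources(declared.resourceDomains);
  return [
    "default-src 'none'",
    `connect-src ${sources(declared.connectDomains)}`,
    `script-src ${assets}`,
    `style-src ${assets}`,
    `img-src ${assets}`,
    `font-src ${assets}`,
    `media-src ${assets}`,
    `worker-src ${assets}`,
  ].join("; ");
}

// Hypothetical probe: exact-origin match on connect-src only (no wildcards).
function allowsConnect(csp: string, target: string): boolean {
  const directive = csp
    .split(";")
    .map((part) => part.trim().split(/\s+/))
    .find((tokens) => tokens[0] === "connect-src");
  if (directive === undefined) return false;
  return directive.slice(1).includes(new URL(target).origin);
}

const policy = buildCsp({ connectDomains: ["https://api.example.com"] });
console.log(policy);
console.log(allowsConnect(policy, "https://api.example.com/data"));
```

This policy also blocks inline scripts and styles, and the probe only inspects the policy string.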

## Changelog

| Date | Change |
| - | - |
| 2025-11-21 | SEP-1865 proposed, unifying the MCP-UI and OpenAI Apps SDK approaches |
| 2025-12-17 | First MCP Apps Working Group meeting |
| 2026-01-26 | Initial stable MCP Apps extension specification published |
| 2026-01-28 | SEP-1865 marked Final |
| 2026-05-21 | Initial charter |