# Core Primitives Charter
Source: https://modelcontextprotocol.io/community/working-groups/core-primitives

Charter for the MCP Core Primitives Working Group.

## Group Type

**Working Group**

## Mission Statement

The Core Primitives Working Group coordinates proposals that improve MCP's core primitives. The [roadmap](/development/roadmap#4-improved-primitives) names the group under its Improved Primitives priority area. The group currently focuses on tool results: their shape, their stability, and their audience.

## Scope

### In Scope

The group currently focuses on three problems with tool results:

* **Tool result shape**: The result contract mixes format and audience across `content`, `structuredContent`, `outputSchema`, and audience annotations. Specifications, extensions, and host documentation also give conflicting guidance on how results are handled. The work covers explicit, format-independent result selection and routing, as well as return types that clients can discover before generating code. The problem statement is under review in [core-primitives-wg#2](https://github.com/modelcontextprotocol/core-primitives-wg/pull/2).
* **Tool result stability**: Client implementations have no stability guarantee for tool result types. The same tool and inputs can yield different result schemas across calls, over time, and across clients. The work covers what stability means for a result type, an identity for that type that clients can compare and pin, and how schema changes are classified and signaled as compatible or breaking.
* **Tool result audience**: `content` and `structuredContent` encode a result's format and leave its destination open. The model, programmatic code, an MCP App view, and the user can each need different data from the same call. The work covers keeping audience distinct from format in the result contract.
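
To make the stability problem concrete, here is a minimal sketch of one way a client might pin a result type and classify a change to its `outputSchema`. It is not a proposal from the group. The helpers `type_id` and `classify_change`, the hash-based identity, the compatibility rules, and the weather schemas are all hypothetical. The sketch assumes flat object schemas and readers that ignore unknown fields.

```python
import hashlib
import json


def type_id(schema):
    """Hypothetical identity: SHA-256 of the schema serialized with sorted keys."""
    canonical = json.dumps(schema, sort_keys=True, separators=(",", ":"))
    return hashlib.sha256(canonical.encode("utf-8")).hexdigest()


def classify_change(old, new):
    """Hypothetical rules, from the point of view of a client pinned to `old`."""
    if type_id(old) == type_id(new):
        return "identical"
    # A field that used to be guaranteed must still be guaranteed.
    if not set(old.get("required", [])) <= set(new.get("required", [])):
        return "breaking"
    new_props = new.get("properties", {})
    for name, spec in old.get("properties", {}).items():
        # Assumption: removing or retyping a known field is breaking.
        if name not in new_props or new_props[name].get("type") != spec.get("type"):
            return "breaking"
    # Assumption: readers ignore unknown fields, so additions are safe.
    return "compatible"


# Illustrative schemas for a hypothetical weather tool.
v1 = {
    "type": "object",
    "properties": {"temperature": {"type": "number"}},
    "required": ["temperature"],
}
v2 = {
    "type": "object",
    "properties": {"temperature": {"type": "number"}, "unit": {"type": "string"}},
    "required": ["temperature"],
}
v3 = {
    "type": "object",
    "properties": {"temperature": {"type": "string"}},
    "required": ["temperature"],
}

print(classify_change(v1, v2))  # compatible: adds an optional field
print(classify_change(v1, v3))  # breaking: retypes an existing field
```

A plain hash is easy to compare and pin, but it changes on any edit, including a reworded description or a reordered `required` list. That is why this sketch needs a separate classification step.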

The roadmap also assigns primitive annotations to the group, which decides whether to apply [content annotations](/specification/2026-07-28/server/resources#annotations) to tool results and resources or to deprecate them if they are not useful.
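
The following sketch illustrates how format and audience are entangled when a host routes a tool result using annotations. It assumes content blocks may carry `annotations.audience` with the values `"user"` and `"assistant"`. The `route` helper, its default policies, and the sample result are hypothetical and do not represent specified host behavior.

```python
def route(result):
    """Hypothetical host policy that splits one tool result by destination."""
    routed = {"assistant": [], "user": [], "code": None}
    for block in result.get("content", []):
        # Assumption: a block with no audience annotation goes to both roles.
        audience = block.get("annotations", {}).get("audience", ["assistant", "user"])
        for role in audience:
            if role in ("assistant", "user"):
                routed[role].append(block)
    # Assumption: structured output goes to programmatic code. The result does
    # not state this; the destination is inferred from the format alone.
    routed["code"] = result.get("structuredContent")
    return routed


# Illustrative result for a hypothetical weather tool.
result = {
    "content": [
        {"type": "text", "text": "It is 21 C in Paris."},
        {
            "type": "text",
            "text": "Source station: PAR-01",
            "annotations": {"audience": ["assistant"]},
        },
    ],
    "structuredContent": {"temperature": 21, "unit": "C"},
}

routed = route(result)
print(len(routed["assistant"]), len(routed["user"]))  # 2 1
```

Both defaults in `route` are host choices, so another host could reasonably send `structuredContent` to the model instead. Under these assumptions there is also no audience value that identifies an MCP App view.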

The roadmap leaves the rest of the priority area open for the group to define.

### Out of Scope

* **Progressive discovery**: Handled by the [Progressive Disclosure WG](/community/working-groups/progressive-disclosure).

### Related Groups

* **[Progressive Disclosure WG](/community/working-groups/progressive-disclosure)**: Handles progressive discovery, a roadmap item in the same priority area that covers how clients learn a server's tools and resources as they need them.
* **[File Uploads WG](/community/working-groups/file-uploads)**: Works on scoped file operations and filesystem-like resource semantics, which the roadmap places in the same priority area.

## Leadership

| Role | Name | Organization | GitHub | Term |
| - | - | - | - | - |
| Lead | Kurtis Van Gent | Google | [@kurtisvg](https://github.com/kurtisvg) | To be confirmed |
| Lead | David Soria Parra | Anthropic | [@dsp-ant](https://github.com/dsp-ant) | To be confirmed |

## Authority & Decision Rights

| Decision Type | Authority Level |
| - | - |
| Meeting logistics & scheduling | WG Leads (autonomous) |
| Proposal prioritization within WG | WG Leads (autonomous) |
| SEP triage & closure (in scope) | WG Leads (autonomous, with documented rationale) |
| Technical design within scope | WG consensus |
| Spec changes (additive) | WG consensus → Core Maintainer approval |
| Spec changes (breaking/fundamental) | WG consensus → Core Maintainer approval + wider review |
| Scope expansion | Core Maintainer approval required |
| WG Member approval | WG Member sponsors |

## Operations

| Meeting | Frequency | Duration | Purpose |
| - | - | - | - |
| Working Session | Weekly | 60 minutes | Technical discussion, proposal review |

Meetings are listed on the [community calendar](https://meet.modelcontextprotocol.io/tag/core-primitives-wg).

Repository: [modelcontextprotocol/core-primitives-wg](https://github.com/modelcontextprotocol/core-primitives-wg).

Discord: `#core-primitives-wg`.

## Deliverables & Success Metrics

### Active Work Items

| Item | Status | Target Date | Champion |
| - | - | - | - |
| Tool result shape | Problem statement approved | To be confirmed | Kurtis Van Gent |
| Tool result stability | Problem statement seeking feedback | To be confirmed | David Soria Parra |
| Tool result audience | To be confirmed | To be confirmed | To be confirmed |

Proposals are developed in the [core-primitives-wg repository](https://github.com/modelcontextprotocol/core-primitives-wg).

### Success Criteria

To be defined by the leads.

## Changelog

| Date | Change |
| - | - |
| 2026-11-11 | Initial charter |