# File Uploads Charter
Source: https://modelcontextprotocol.io/community/working-groups/file-uploads

Charter for the MCP File Uploads Working Group.

## Group Type

**Working Group**

## Mission Statement

The File Uploads Working Group (WG) defines how MCP tools and elicitation requests declare file
inputs so that hosts can present native file pickers and pass user-selected file content to servers.
Today, servers that need a file from the user resort to prose instructions asking for base64 strings
or local paths, which produces an inconsistent user experience and pushes encoding details onto end
users. This WG will specify a minimal, schema-level mechanism for declaring file inputs and the wire
format for delivering their content, anchored on the Specification Enhancement Proposal
[SEP-2356](https://github.com/modelcontextprotocol/modelcontextprotocol/pull/2356).
As a secondary goal, the WG covers how a tool returns a file that is too large for a JSON-RPC message
or that needs authorization to fetch.
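
To make "schema-level mechanism" concrete, here is a minimal sketch of a tool input schema that marks
one property as a file input, plus the lookup a host could run to decide where to show a picker. The
`x-mcp-file` keyword, the `accept` and `maxSize` fields, and the file object's shape follow Claude's
connector docs; the sample tool is for illustration.

```typescript
// Descriptor fields as shown in Claude's connector docs.
interface FileInputDescriptor {
  accept?: string[]; // MIME types, as a hint
  maxSize?: number; // upper bound in bytes
}

interface PropertySchema {
  type?: string;
  description?: string;
  const?: string;
  minLength?: number;
  maxLength?: number;
  minimum?: number;
  properties?: Record<string, PropertySchema>;
  required?: string[];
  "x-mcp-file"?: FileInputDescriptor;
}

interface InputSchema {
  type: "object";
  properties: Record<string, PropertySchema>;
  required?: string[];
}

// Hypothetical tool: one file input and one ordinary string input.
const summarizeSchema: InputSchema = {
  type: "object",
  properties: {
    document: {
      type: "object",
      description: "The PDF to summarize, up to 5 MiB",
      "x-mcp-file": { accept: ["application/pdf"], maxSize: 5 * 1024 * 1024 },
      properties: {
        id: { type: "string", minLength: 1, maxLength: 128 },
        name: { type: "string" },
        mimeType: { type: "string" },
        size: { type: "integer", minimum: 0 },
        digest: {
          type: "object",
          properties: {
            algorithm: { const: "sha-256" },
            value: { type: "string" },
          },
          required: ["algorithm", "value"],
        },
      },
      required: ["id", "mimeType", "size"],
    },
    language: { type: "string", description: "Language of the summary" },
  },
  required: ["document"],
};

// Returns the names of properties that carry a file input descriptor.
function findFileInputs(schema: InputSchema): string[] {
  return Object.keys(schema.properties).filter(
    (key) => schema.properties[key]["x-mcp-file"] !== undefined,
  );
}

console.log(findFileInputs(summarizeSchema).join(", ")); // prints "document"
```

In this sketch the property is an `object` schema, with `x-mcp-file` on the file object itself.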

## Scope

### In Scope

* **Specification Work**: SEPs defining declarative file input descriptors on tool input schemas and
  elicitation request schemas, the wire encoding for file content, and host-side handling
  requirements.
* **File Downloads (secondary)**: How a tool returns a file that is too large for a JSON-RPC message
  or that needs authorization to fetch. Upload work takes priority.
* **Reference Implementations**: SDK types and helpers for `FileInputDescriptor`, data URI encoding,
  and a sample host flow demonstrating picker invocation and value substitution.
* **Cross-Cutting Concerns**: Coordination with the MCP Apps WG where embedded UI surfaces present
  their own file pickers, and with the Security Interest Group (IG) on host-side validation
  requirements.
* **Documentation**: Specification sections covering file input declaration and a migration guide
  for servers currently using ad-hoc base64 instructions.
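
The data URI encoding and value substitution named in the reference implementation item could look
roughly like the following sketch. It assumes base64 `data:` URIs as the wire encoding; the helper
names and the `PickedFile` type are hypothetical, not SDK APIs, and the picker is reduced to a map of
files the user has already selected.

```typescript
// Hypothetical result of a native file picker.
interface PickedFile {
  mimeType: string;
  bytes: Uint8Array;
}

// Host side: encode file bytes as a base64 data URI (assumed wire format).
function toDataUri(picked: PickedFile): string {
  let binary = "";
  for (let i = 0; i < picked.bytes.length; i++) {
    binary += String.fromCharCode(picked.bytes[i]);
  }
  return `data:${picked.mimeType};base64,${btoa(binary)}`;
}

// Server side: recover the media type and bytes, rejecting non-base64 URIs.
function fromDataUri(uri: string): PickedFile {
  const match = /^data:([^,]*);base64,(.*)$/.exec(uri);
  if (match === null) {
    throw new Error("expected a base64 data URI");
  }
  const binary = atob(match[2]);
  const bytes = new Uint8Array(binary.length);
  for (let i = 0; i < binary.length; i++) {
    bytes[i] = binary.charCodeAt(i);
  }
  return { mimeType: match[1], bytes };
}

// Copies the tool arguments and fills each picked field with its data URI.
function substituteFileInputs(
  toolArgs: Record<string, unknown>,
  pickedFiles: Record<string, PickedFile>,
): Record<string, unknown> {
  const result: Record<string, unknown> = { ...toolArgs };
  Object.keys(pickedFiles).forEach((field) => {
    result[field] = toDataUri(pickedFiles[field]);
  });
  return result;
}

const filledArgs = substituteFileInputs(
  { language: "en" },
  { document: { mimeType: "text/plain", bytes: new Uint8Array([72, 105]) } }, // "Hi"
);
console.log(filledArgs.document); // prints "data:text/plain;base64,SGk="
```

The host performs the encoding, so the user only ever selects a file and never handles base64.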

### Out of Scope

* Server-to-client delivery of small files, which Resources and `BlobResourceContents` already cover.
* Changes to the transport layer or session model.

The WG may evaluate approaches such as streaming, chunked transfer, or presigned upload URLs as part
of its design work. Whether any of them lands in the initial SEP or in a follow-up is a WG decision
rather than a charter constraint.
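
The line between small files (already covered by Resources) and files that are too large for a
JSON-RPC message depends on the encoded size, since base64 turns every 3 bytes into 4 characters. A
minimal sketch of that decision follows; the 1 MiB budget, the function names, and the
`"out-of-band"` label are assumptions, not values the charter or the specification defines.

```typescript
// Hypothetical per-message budget for inline base64 content, in characters.
const INLINE_BUDGET = 1024 * 1024;

type Delivery = "inline" | "out-of-band";

// Padded base64 emits 4 characters per 3-byte group, rounding up.
function base64Length(byteCount: number): number {
  return 4 * Math.ceil(byteCount / 3);
}

// Inline only when no authorization is needed and the encoded form fits.
function chooseDelivery(byteCount: number, needsAuthorization: boolean): Delivery {
  if (needsAuthorization || base64Length(byteCount) > INLINE_BUDGET) {
    return "out-of-band";
  }
  return "inline";
}

console.log(chooseDelivery(600000, false)); // prints "inline" (800000 characters)
console.log(chooseDelivery(900000, false)); // prints "out-of-band" (1200000 characters)
```

The second file is under 1 MiB on disk but exceeds the assumed budget once encoded, which is why the
check runs on the encoded length.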

### Related Groups

* **MCP Apps WG**: Embedded app UIs may surface their own file pickers; the descriptor format
  should be reusable in that context.
* **[Security IG](/community/interest-groups/security)**: Host-side validation requirements for
  user-supplied file content (the SEP references
  [OWASP ASVS V5](https://owasp.org/projects/asvs) for general upload hygiene).
* **Tool Annotations IG**: File input descriptors are a form of input-parameter metadata and should
  remain consistent with the broader annotation taxonomy.
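
As an illustration of what host-side validation might involve, the sketch below checks size, declared
MIME type, and (for PNG only) the file signature before content is sent to a server. The `accept` and
`maxSize` fields match those of `x-mcp-file` in Claude's connector docs; the actual requirements are for the WG and
the Security IG to define.

```typescript
// Constraint fields as shown for `x-mcp-file` in Claude's connector docs.
interface FileConstraints {
  accept?: string[]; // MIME types
  maxSize?: number; // upper bound in bytes
}

// The 8-byte signature at the start of every PNG file.
const PNG_SIGNATURE = [0x89, 0x50, 0x4e, 0x47, 0x0d, 0x0a, 0x1a, 0x0a];

// Matches "image/png" against "image/png", ignoring case.
function matchesAccept(mimeType: string, accept: string[]): boolean {
  const actual = mimeType.toLowerCase();
  return accept.some((expected) => actual === expected.toLowerCase());
}

// Returns a list of problems; an empty list means these checks passed.
function validateFile(bytes: Uint8Array, mimeType: string, rules: FileConstraints): string[] {
  const problems: string[] = [];
  if (rules.maxSize !== undefined && bytes.length > rules.maxSize) {
    problems.push("file exceeds maxSize");
  }
  if (rules.accept !== undefined && !matchesAccept(mimeType, rules.accept)) {
    problems.push("MIME type not accepted");
  }
  // The declared type can be wrong, so compare it with the leading bytes.
  if (mimeType.toLowerCase() === "image/png" && !PNG_SIGNATURE.every((b, i) => bytes[i] === b)) {
    problems.push("content does not match declared type");
  }
  return problems;
}

const imageRules: FileConstraints = { accept: ["image/png"], maxSize: 1024 };
const fakePng = new Uint8Array([72, 105]); // text bytes labeled as PNG
console.log(validateFile(fakePng, "image/png", imageRules).join("; "));
// prints "content does not match declared type"
```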

## Leadership

| Role | Name | Organization | GitHub | Term |
| - | - | - | - | - |
| Lead | Den Delimarsky | Anthropic | [@localden](https://github.com/localden) | Initial |

Sponsored by Den Delimarsky ([@localden](https://github.com/localden)) and Nick Cooper
([@nickcoai](https://github.com/nickcoai)).

## Authority & Decision Rights

| Decision Type | Authority Level |
| - | - |
| Meeting logistics & scheduling | WG Leads (autonomous) |
| Proposal prioritization within WG | WG Leads (autonomous) |
| SEP triage & closure (in scope) | WG Leads (autonomous, with documented rationale) |
| Technical design within scope | WG consensus |
| Spec changes (additive) | WG consensus → Core Maintainer approval |
| Spec changes (breaking/fundamental) | WG consensus → Core Maintainer approval + wider review |
| Scope expansion | Core Maintainer approval required |
| WG Member approval | WG Member sponsors |

## Membership

| Name | Organization | GitHub | Discord | Level |
| - | - | - | - | - |
| Den Delimarsky | Anthropic | [@localden](https://github.com/localden) | | Lead |
| Nick Cooper | OpenAI | [@nickcoai](https://github.com/nickcoai) | | WG Member |
| Olivier Chafik | Anthropic | [@ochafik](https://github.com/ochafik) | | WG Member |

## Operations

| Meeting | Frequency | Duration | Purpose |
| - | - | - | - |
| Working Session | Biweekly | 30 min | Technical discussion, proposal review |

Discord: `#file-uploads-wg`

## Deliverables & Success Metrics

### Active Work Items

| Item | Status | Target Date | Champion |
| - | - | - | - |
| [SEP-2356: Declarative file inputs](https://github.com/modelcontextprotocol/modelcontextprotocol/pull/2356) | Draft | End of May | [@ochafik](https://github.com/ochafik) |
| TypeScript SDK reference implementation | | End of May | [@ochafik](https://github.com/ochafik) |
| Reference implementation in a second Tier-1 SDK | | End of June | TBD |

### Success Criteria

* An accepted SEP defining the file input descriptor and wire encoding.
* Reference implementations in at least two Tier-1 SDKs.
* At least one production host rendering a native file picker from the descriptor.
* Conformance test coverage for the new schema keyword that declares file inputs.

## Changelog

| Date | Change |
| - | - |
| 2026-04-23 | Initial charter |
| 2026-10-21 | Add file downloads to scope as a secondary item |