# Filesystems Charter
Source: https://modelcontextprotocol.io/community/working-groups/filesystems

Charter for the MCP Filesystems Working Group.

## Group Type

**Working Group**

## Mission Statement

The Filesystems Working Group aligns MCP Resources with general filesystem semantics, so that MCP clients have one
efficient interface for discovering, retrieving and modifying filesystem-shaped resources across sources. Agent
platforms are converging on presenting services to models as filesystems, and the Resources primitive already
addresses content by URI under a [`file://` scheme the specification defines as identifying "resources that behave like
a filesystem"](/specification/draft/server/resources#common-uri-schemes). The WG will determine which filesystem
semantics fit MCP and produce one or more Extensions Track SEPs that apply those semantics consistently to Resources.
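
To make "filesystem semantics over URIs" concrete, the minimal sketch below derives a hierarchy from a flat set of
`file://` URIs and discovers content in three ways: one level below a URI, a whole subtree, and a glob match. The URIs,
the function names, the trailing-slash convention for directories and the use of Python's `fnmatch` for globbing are
all assumptions for illustration, not operations the WG has adopted.

```python
from fnmatch import fnmatchcase

# Hypothetical flat set of resource URIs held by a server.
URIS = [
    "file:///project/README.md",
    "file:///project/src/main.py",
    "file:///project/src/util/io.py",
    "file:///project/docs/guide.md",
]


def _as_prefix(uri: str) -> str:
    """Ensure a trailing slash, so '/project' does not also match '/project2'."""
    return uri if uri.endswith("/") else uri + "/"


def walk(uris: list[str], root: str) -> list[str]:
    """Hypothetical subtree traversal: every URI below root, at any depth."""
    prefix = _as_prefix(root)
    return sorted(u for u in uris if u.startswith(prefix) and u != prefix)


def list_one_level(uris: list[str], parent: str) -> list[str]:
    """Hypothetical readdir-like listing: immediate children of parent only."""
    prefix = _as_prefix(parent)
    entries = set()
    for uri in walk(uris, parent):
        # Keep the first path segment; assumption: a trailing "/" marks a directory.
        head, sep, _ = uri[len(prefix):].partition("/")
        entries.add(prefix + head + sep)
    return sorted(entries)


def glob(uris: list[str], root: str, pattern: str) -> list[str]:
    """Hypothetical server-side glob over paths relative to root."""
    prefix = _as_prefix(root)
    # fnmatch's "*" also matches "/", so "*.md" matches at any depth here.
    return [u for u in walk(uris, root) if fnmatchcase(u[len(prefix):], pattern)]
```

Here `list_one_level(URIS, "file:///project")` returns `README.md` plus the `docs/` and `src/` directories, while
`glob(URIS, "file:///project", "*.md")` returns both Markdown files. Whether `*` crosses a path separator is one example
of a detail a SEP would need to settle.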

## Scope

### In Scope

* **Specification Work**: One or more Extensions Track SEPs defining resource operations, covering:
  1. **Scoped listing and directory traversal.** Investigate hierarchy-aware listing scoped to a URI. This includes an
     operation that enumerates one level below a URI (analogous to `readdir`), traversal of a whole subtree, and how
     both relate to the existing flat `resources/list` operation.
  2. **Server-side search.** Investigate search and glob matching evaluated by the server, so a client can find content
     without listing and reading every resource. This goes beyond resource templates, which describe the URIs a server
     accepts. Together with scoped listing and traversal, this covers how a client discovers content on a server.
  3. **Read semantics.** Investigate which filesystem read semantics fit MCP, including bulk reads of several URIs in
     one request and whether the protocol can support a `seek` operation.
  4. **Write and metadata operations.** Define create, update, delete, and a metadata read (`stat`) that reports the
     existence, size and last-modified time of one URI without fetching the body.
  5. **Optimistic concurrency control.** Specify how two writers avoid a lost update, and how a client creates a
     resource under a create-if-absent precondition.
  6. **Typed errors.** Define errors for resource operations, e.g. not found, already exists, precondition failed and
     permission denied, so a client handles a failure the same way across servers. Currently, a missing resource
     returns the generic `-32602` (Invalid Params).
  7. **Change notification and caching.** Specify how filesystem operations interact with
     `notifications/resources/updated`, the time-to-live and cache scope fields `ttlMs` and `cacheScope`, and the
     `lastModified` annotation.
* **Cross-Cutting Concerns**: Reconcile the proposals that extend the Resources primitive into one coherent design.
  [SEP-2571, Resource Submission for Agent Coordination](https://github.com/modelcontextprotocol/modelcontextprotocol/pull/2571)
  proposes `resources/create` and `resources/delete`.
  [SEP-2532, Resource Streaming for Binary Content Delivery](https://github.com/modelcontextprotocol/modelcontextprotocol/pull/2532)
  proposes `resources/stream`.
  [SEP-1708, MCP Client-Brokered Filesystem Access](https://github.com/modelcontextprotocol/modelcontextprotocol/issues/1708)
  proposed a `files/*` method family standing beside Resources, and was closed on 23 January 2026.
* **Documentation**: Document the adopted filesystem semantics in the specification, and give server authors guidance
  on choosing between a resource operation and a tool-based one.
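
Items 4 to 6 of the specification work interact: a `stat` can expose a token that a later write presents as a
precondition, and typed errors tell the client why the write failed. The sketch below shows one possible shape, assuming
a server-issued integer version as the token. The class, method and error names, the `version` field and the
`if_version` parameter are hypothetical; the WG has not yet chosen a mechanism.

```python
import threading
from dataclasses import dataclass
from datetime import datetime, timezone
from itertools import count
from typing import Optional


class ResourceError(Exception):
    """Hypothetical base class for typed resource errors."""


class NotFound(ResourceError): pass
class AlreadyExists(ResourceError): pass
class PreconditionFailed(ResourceError): pass


@dataclass(frozen=True)
class Stat:
    size: int
    last_modified: datetime
    version: int  # assumption: token that changes on every write


class Store:
    """Hypothetical in-memory resource store with optimistic concurrency control."""

    def __init__(self) -> None:
        self._items: dict[str, tuple[bytes, Stat]] = {}
        self._versions = count(1)  # never reused, even after delete and re-create
        self._lock = threading.Lock()  # makes check-then-write atomic

    def _put(self, uri: str, body: bytes) -> Stat:
        meta = Stat(len(body), datetime.now(timezone.utc), next(self._versions))
        self._items[uri] = (body, meta)
        return meta

    def _require(self, uri: str, if_version: int) -> None:
        if uri not in self._items:
            raise NotFound(uri)
        if self._items[uri][1].version != if_version:
            raise PreconditionFailed(uri)  # another writer got there first

    def stat(self, uri: str) -> Optional[Stat]:
        """Metadata only; None means the resource does not exist."""
        with self._lock:
            item = self._items.get(uri)
            return item[1] if item else None

    def create(self, uri: str, body: bytes) -> Stat:
        """Create-if-absent: never overwrites an existing resource."""
        with self._lock:
            if uri in self._items:
                raise AlreadyExists(uri)
            return self._put(uri, body)

    def update(self, uri: str, body: bytes, if_version: int) -> Stat:
        with self._lock:
            self._require(uri, if_version)
            return self._put(uri, body)

    def delete(self, uri: str, if_version: int) -> None:
        with self._lock:
            self._require(uri, if_version)
            del self._items[uri]
```

If two writers observe the same version, the first `update` succeeds and the second raises `PreconditionFailed`. The
second writer can then re-read, merge and retry instead of silently overwriting the first writer's change.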

### Out of Scope

* A parallel `files/*` primitive standing beside Resources. The WG broadens the existing Resources primitive.
* A complete mapping of POSIX or another operating system's filesystem API. The WG will select the semantics that fit a
  client-server protocol and document the rationale for any exclusions.
* Host-side sandbox and local-disk semantics. The WG standardizes the client and server wire format. How a host
  materializes resources into a filesystem for the model stays a host concern.
* Authorization policy for filesystem operations, beyond stating where the existing MCP authorization specification
  applies.

### Related Groups

* **File Uploads WG.** Both groups transfer content to a server. Coordination is needed on where an upload-oriented flow
  ends and a resource write operation begins. Discovery, search, metadata and small inline writes do not depend on
  large-content transfer, and can progress independently of it. Tools already return resource links, so the groups
  should also agree on whether a tool input that takes a file can take a reference to a Resource.
* **[Skills Over MCP WG](/community/working-groups/skills-over-mcp).** The published
  [Skills extension](/extensions/skills/overview) uses Resources for file reads and defines optional directory reading.
  It does not depend on filesystem write operations. The groups should coordinate on future resource operations that
  affect skills.
* **Agents IG.** Multi-agent and job orchestration systems are the motivating consumers of shared filesystem semantics.

## Leadership

| Role | Name | Organization | GitHub | Term |
| - | - | - | - | - |
| Lead | Sambhav Kothari | Bloomberg | [@sambhav](https://github.com/sambhav) | Initial |
| Lead | Ola Hungerford | Nordstrom | [@olaservo](https://github.com/olaservo) | Initial |
| Lead | Daniel Temesgen | Bloomberg | [@DanielTemesgen](https://github.com/DanielTemesgen) | Initial |

## Authority & Decision Rights

| Decision Type | Authority Level |
| - | - |
| Meeting logistics & scheduling | WG Leads (autonomous) |
| Proposal prioritization within WG | WG Leads (autonomous) |
| SEP triage & closure (in scope) | WG Leads (autonomous, with documented rationale) |
| Technical design within scope | WG consensus |
| Spec changes (additive) | WG consensus → Core Maintainer approval |
| Spec changes (breaking/fundamental) | WG consensus → Core Maintainer approval + wider review |
| Scope expansion | Core Maintainer approval required |
| WG Member approval | WG Member sponsors |

## Membership

| Name | Organization | GitHub | Discord | Level |
| - | - | - | - | - |
| Michael Cheah | Bloomberg | [@michaelcheah](https://github.com/michaelcheah) | | WG Member |

## Operations

| Meeting | Frequency | Duration | Purpose |
| - | - | - | - |
| Working Session | Biweekly | 60 minutes | Technical discussion, proposal review |

Discord: `#filesystems-wg`.

**Note:** The cadence above is provisional and may change once the first working session sets it.

## Deliverables & Success Metrics

### Active Work Items

| Item | Status | Target Date | Champion |
| - | - | - | - |
| SEP: Filesystem Operations for Resources | Ideating | | TBD |
| Take up SEP-2571 with its author | Ideating | | TBD |

The group's first act is to take up SEP-2571 with its author, since it already covers create and delete.

### Success Criteria

* One or more accepted Extensions Track SEPs defining scoped listing and directory traversal, server-side search, and
  the supported read, write and metadata semantics, including bulk reads. The accepted work must record the WG's
  conclusion on `seek`, define an optimistic concurrency control mechanism and a set of typed errors, and specify the
  interaction with `notifications/resources/updated`, `ttlMs`, `cacheScope` and `lastModified`.
* A resolution for each proposal in this space. SEP-2571 and SEP-2532 are open at the time of writing, and each should
  end up folded in, superseded, or explicitly scoped out.
* Reference implementations in at least two Tier 1 SDKs.
* Two independent server implementations exercising the adopted filesystem operations against a common client.
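
The first criterion asks how filesystem operations interact with change notifications, `ttlMs` and `lastModified`. The
client-side sketch below shows the existing caching rules: `ttlMs` bounds how long a body is served without a re-fetch,
and `notifications/resources/updated` evicts the entry at once. The `ResourceCache` class and the `read` and `now_ms`
callables are the example's own, and `cacheScope` and `lastModified` are not modeled.

```python
from dataclasses import dataclass
from typing import Callable


@dataclass
class Entry:
    body: bytes
    expires_at: int


class ResourceCache:
    """Example client cache."""

    def __init__(
        self,
        read: Callable[[str], tuple[bytes, int]],  # body, ttlMs
        now_ms: Callable[[], int],
    ) -> None:
        self._read, self._now_ms = read, now_ms
        self._entries: dict[str, Entry] = {}

    def get(self, uri: str) -> bytes:
        entry = self._entries.get(uri)
        if entry is not None and self._now_ms() < entry.expires_at:
            return entry.body  # still fresh: no request sent
        # Missing or stale: fetch the body again.
        body, ttl_ms = self._read(uri)
        self._entries[uri] = Entry(body, self._now_ms() + ttl_ms)
        return body

    def on_notification(self, message: dict) -> None:
        """Drop the cached entry named by a resource-updated notification."""
        if message.get("method") == "notifications/resources/updated":
            self._entries.pop(message["params"]["uri"], None)
```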

## Changelog

| Date | Change |
| - | - |
| 2026-10-27 | Add search, bulk reads and typed errors to resource scope |
| 2026-09-10 | Broaden scope to filesystem semantics |
| 2026-08-24 | Initial charter |