# Governance Working Group Charter
Source: https://modelcontextprotocol.io/community/working-groups/governance

Charter for the MCP Governance Working Group.

## Group Type

**Working Group**

## Mission Statement

The Governance Working Group (WG) refines, documents, and stewards MCP's governance processes and community values, providing a single home for revising the project's governance documentation as the project grows. It also serves as an advisory voice channel: it surfaces community concerns to Core Maintainers and stewards the contribution culture that helps people advance through the [contributor ladder](/community/contributor-ladder). Over time, the WG aspires to become a standing consultation forum for contested governance decisions and, in the longer term, to support representative community participation in the broader MCP organization.

## Scope

### In Scope

* **Governance Documentation Stewardship**: Content under `docs/community/` covering governance, contributor-ladder, sep-guidelines, working-interest-groups, communication, antitrust, and project policies. Editorial revisions land autonomously; substantive revisions start with WG consensus and then follow the route in Authority & Decision Rights below. Two kinds of pages require closer collaboration with their owner: pages owned outside this WG, and the WG and Interest Group (IG) charter pages that CODEOWNERS gates to Core Maintainers. The WG proposes changes to those pages but does not land them.
* **Decision Recording**: Defining what counts as a project decision, who ratifies it, and how it is recorded across meeting notes, GitHub Discussions, and the SEP record.
* **Code of Conduct Stewardship**: Drafting, revising, and maintaining the Code of Conduct text and adjacent reporting/escalation documentation. Content revisions go through WG consensus → Core Maintainer approval.
* **Community Values**: Stewarding MCP's stated community values, including landing the output of the in-progress values workshop as a public artifact under `docs/community/`.
* **Contribution Culture & Mentorship**: Encouraging mentorship as a culture (not a formal pairing program in v0.1) and stewarding how contributors move between contributor ladder tiers in practice, in coordination with [SEP-2148](/seps/2148-contributor-ladder).
* **Voice Channel**: Surfacing community concerns from contributors and observers to Core Maintainers in an advisory, non-binding capacity. Concerns arrive in `#governance-wg` or at the monthly working session; the Lead carries those needing Core Maintainer attention to the monthly Core Maintainer plus WG/IG leads meeting.
* **Cross-Cutting Coordination**: Coordination with other WGs and IGs on governance processes that affect them. The WG sets the framework; per-group operations remain with the groups themselves.

### Out of Scope

* **Specification authorship**: Protocol changes go through the [SEP process](/community/sep-guidelines) and the relevant spec-producing Working Group. The Governance WG never owns spec sections. It may sponsor a SEP that changes a governance process.
* **Maintainer selection and succession**: Lead Maintainers appoint Core Maintainers; Core Maintainers approve Maintainers. The WG may recommend process improvements but does not pick people.
* **Individual Code of Conduct moderation decisions**: Receipt, investigation, and adjudication of individual incident reports are not within this WG's purview. The WG's near-term goal is to receive aggregated, anonymized trend reports from whoever performs incident handling, to inform policy revision.
* **Per-SDK governance**: Owned by the [SDK Working Group](/community/working-groups/sdk).
* **Per-WG/IG internal operations**: Each group runs its own meetings, prioritization, and member coordination; the Governance WG sets the framework only.
* **Maintainer disputes and interpersonal conflict resolution outside the Code of Conduct**: Explicitly out of scope for v0.1. Scoping a possible escalation path is a candidate future deliverable; claiming the role itself is not.

### Related Groups

* **Core Maintainers**: Material governance changes, Code of Conduct content revisions, and contributor ladder structural changes require Core Maintainer approval, by the route in Authority & Decision Rights below. The Lead represents the WG at the monthly Core Maintainer plus WG/IG leads meeting and surfaces community concerns there in an advisory capacity.
* **All other Working Groups and Interest Groups**: The WG sets the governance framework that all groups inherit ([charter template](/seps/2149-working-group-charter-template), decision rights, meeting requirements). Per-group operations remain with the groups themselves. Interest Groups route governance questions here.
* **SDK Working Group**: Coordination on the boundary between project-wide governance and per-SDK governance, which that group owns.
* **Future Code of Conduct handling body**: Once the Code of Conduct (CoC) reporting and handling path is formalized, the body that handles individual incidents will share aggregated, anonymized trend reports with the WG to inform policy revision.

## Leadership

| Role | Name | Organization | GitHub | Term |
| - | - | - | - | - |
| Lead (Interim) | Sarah Novotny | Independent (contract Anthropic) | [@sarahnovotny](https://github.com/sarahnovotny) | Not to exceed 1 year |

Sponsored by David Soria Parra ([@dsp-ant](https://github.com/dsp-ant)).

### Lead Selection & Succession

The current Lead serves an interim term of no more than one year from the charter approval date
recorded in the Changelog. When a Lead seat opens (the interim term ends, a Lead steps down, or
the WG agrees to add a seat), the WG fills it as follows:

* Any WG Member may self-nominate or be nominated by another WG Member.
* Candidates must meet the Lead requirements in the
  [Working and Interest Groups](/community/working-interest-groups) documentation, and the group's
  leadership must retain sponsorship from at least two Core Maintainers or one Lead Maintainer.
* Selection is by WG consensus using the standard decision-making process (lazy consensus, falling
  back to a formal vote), then ratified by Core Maintainers as a charter amendment, since the
  Leadership table is part of this charter.
* The org-diversity invariant (no more than 2 Leads from any single organization; see Membership)
  is enforced at selection time.
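
Two of the selection rules above are mechanical checks: the sponsorship threshold and the org-diversity cap. A minimal sketch follows, assuming each Lead maps to exactly one organization label. The function names are hypothetical, and the charter does not say how independent Leads are counted, so the sketch simply treats the label as given.

```python
from collections import Counter

MAX_LEADS_PER_ORG = 2  # org-diversity invariant stated in this charter


def sponsorship_ok(core_sponsors: int, lead_sponsors: int) -> bool:
    """Hypothetical check: two Core Maintainers or one Lead Maintainer."""
    return core_sponsors >= 2 or lead_sponsors >= 1


def org_cap_ok(sitting_lead_orgs: list[str], candidate_org: str) -> bool:
    """Hypothetical check: seating the candidate keeps their org within the cap.

    Assumption: one organization label per Lead.
    """
    counts = Counter(sitting_lead_orgs)
    return counts[candidate_org] + 1 <= MAX_LEADS_PER_ORG


# Placeholder organization names, for illustration only.
print(org_cap_ok(["Org A", "Org B"], "Org A"))  # True
print(org_cap_ok(["Org A", "Org A"], "Org A"))  # False
```

Passing both checks is not enough on its own: the candidate must also be a nominated WG Member who meets the Lead requirements, and WG consensus and Core Maintainer ratification still decide the seat.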

## Authority & Decision Rights

| Decision Type | Authority Level |
| - | - |
| Meeting logistics & scheduling | WG Leads (autonomous) |
| WG roadmap and review-queue submissions | WG Leads (autonomous) |
| Proposal prioritization within the WG | WG Leads (autonomous) |
| Editorial revisions to existing governance docs (typos, clarifications, link fixes) | WG Leads (autonomous, with documented rationale) |
| Amendments to [Governance](/community/governance) | WG consensus to recommend → Lead Maintainer proposes → [amendment procedure](/community/governance#amendments) |
| Substantive revisions to other governance docs | WG consensus to sponsor → [Process SEP](/community/sep-guidelines#sep-types) → Core Maintainer vote |
| New governance policy | WG consensus to sponsor → [Process SEP](/community/sep-guidelines#sep-types) → Core Maintainer vote |
| New doc under `docs/community/` that sets no policy | WG consensus → Core Maintainer approval |
| Changes to a page owned outside this WG | Proposed to that owner; owner decides |
| Code of Conduct content revision | WG consensus → Core Maintainer approval |
| Code of Conduct individual incident handling | Out of scope (handled elsewhere) |
| Contributor ladder structural changes | WG consensus to sponsor → [Process SEP](/community/sep-guidelines#sep-types) → Core Maintainer vote + community comment period |
| Onboarding & mentorship culture and practice docs | WG consensus (autonomous) |
| Surfacing community concerns to Core Maintainers | WG consensus (advisory; non-binding) |
| Scope expansion | Core Maintainer approval required |
| Amendments to this charter | WG consensus → Core Maintainer approval |
| WG Member approval | WG Member sponsors (subject to org-diversity cap; see Membership) |

The "editorial vs. substantive" line is intentionally narrow: typos, clarifications, broken-link fixes, and rewordings that do not change meaning are editorial. Anything that changes the meaning, scope, or applicability of an existing rule is substantive.
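
To show how ownership and the editorial/substantive test combine with the table, here is a minimal routing sketch for revisions to existing docs. The function name and page keys are hypothetical. The order of checks (ownership first, then the editorial test, then the page-specific route) is an assumption drawn from the Scope section. New docs, new policy, and amendments to this charter are left out.

```python
# Hypothetical page keys; route strings paraphrase the decision table.
SUBSTANTIVE_ROUTES = {
    "governance": "WG consensus → Lead Maintainer proposes → amendment procedure",
    "code-of-conduct": "WG consensus → Core Maintainer approval",
    "contributor-ladder-structure": (
        "WG consensus → Process SEP → Core Maintainer vote + community comment period"
    ),
    "onboarding-mentorship": "WG consensus (autonomous)",
}
DEFAULT_ROUTE = "WG consensus → Process SEP → Core Maintainer vote"


def route_revision(page: str, changes_rule: bool, owned_elsewhere: bool = False) -> str:
    """Return the approval route for a revision to an existing doc.

    changes_rule is True when meaning, scope, or applicability changes.
    """
    # Assumption: outside ownership wins even for editorial fixes.
    if owned_elsewhere:
        return "Proposed to that owner; owner decides"
    if not changes_rule:
        return "WG Leads (autonomous, with documented rationale)"
    # Pages without a dedicated row fall back to the Process SEP route.
    return SUBSTANTIVE_ROUTES.get(page, DEFAULT_ROUTE)


print(route_revision("communication", changes_rule=False))
print(route_revision("communication", changes_rule=True))
```

Deciding `changes_rule` is the human judgment call; the sketch only shows what follows from it.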

Pull request creation on the specification repository is limited to
[members](/community/contributor-ladder#member) of the `modelcontextprotocol` GitHub organization.
WG Members who are not organization members draft governance doc changes from a fork or a WG-owned
repository; an organization member in the WG opens the pull request and names the author.

## Membership

Membership eligibility follows the standard WG model defined in the [Working and Interest Groups](/community/working-interest-groups) documentation. Becoming a WG Member requires sustained participation over 3 months, meaningful contributions (for this WG: governance doc drafting, reviews, or discussion facilitation), nomination by an existing WG Member or Lead, and no objections from Leads, Core Maintainers, or Lead Maintainers within 7 days. One additional structural rule applies: **no more than 2 Leads from any single organization**. This invariant holds throughout each term.

| Name | Organization | GitHub | Discord | Level |
| - | - | - | - | - |
| Sarah Novotny | Independent (contract Anthropic) | [@sarahnovotny](https://github.com/sarahnovotny) | @sarahnovotny | Lead |
| Andreas Schlapbach | TBD | [@schlpbch](https://github.com/schlpbch) | | WG Member |
| Lin Sun | Solo.io | [@linsun](https://github.com/linsun) | | WG Member |
| Peder Holdgaard Pedersen | Saxo Bank / MCP Maintainer & Community Moderator | [@PederHP](https://github.com/PederHP) | @pederhp | WG Member |
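
The WG Member criteria above can be read as a small status check. The sketch below uses hypothetical names. The charter does not spell out when the 7-day objection window opens, so the sketch takes that date as an input.

```python
from dataclasses import dataclass, field
from datetime import date, timedelta

OBJECTION_WINDOW = timedelta(days=7)
NOMINATORS = {"WG Member", "Lead"}
OBJECTORS = {"Lead", "Core Maintainer", "Lead Maintainer"}


@dataclass
class Nomination:  # hypothetical record, not part of any MCP tooling
    sustained_participation: bool  # sustained participation over 3 months
    contributed: bool  # doc drafting, reviews, or discussion facilitation
    nominator_role: str
    window_opens_on: date
    objections: list[tuple[str, date]] = field(default_factory=list)


def nomination_status(n: Nomination, today: date) -> str:
    if not n.sustained_participation or not n.contributed or n.nominator_role not in NOMINATORS:
        return "ineligible"
    deadline = n.window_opens_on + OBJECTION_WINDOW
    if any(
        role in OBJECTORS and n.window_opens_on <= day <= deadline
        for role, day in n.objections
    ):
        return "objected"
    return "approved" if today > deadline else "pending"


example = Nomination(True, True, "WG Member", date(2027, 1, 4))
print(nomination_status(example, date(2027, 1, 8)))   # pending
print(nomination_status(example, date(2027, 1, 12)))  # approved
```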

## Operations

| Meeting | Frequency | Duration | Purpose |
| - | - | - | - |
| Working Session | Monthly | 60 min | Doc work, member coordination, scheduled deliberation |

The monthly working session is a standing slot and is not cancelled for lack of an agenda. Leads
publish an agenda in `#governance-wg` at least 48 hours ahead when items are known. If three
consecutive sessions draw neither attendance nor agenda items, the Leads propose a reduced cadence
or retirement to the Core Maintainers.
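
The three-session trigger requires both conditions at once, which a short sketch makes explicit. It assumes sessions are logged in order as hypothetical `(attendees, agenda_items)` counts.

```python
def cadence_review_due(sessions: list[tuple[int, int]], threshold: int = 3) -> bool:
    """Hypothetical check: True once `threshold` consecutive sessions are empty.

    Each entry is (attendees, agenda items), oldest first.
    """
    streak = 0
    for attendees, agenda_items in sessions:
        # A session counts as empty only with no attendance and no agenda items.
        if attendees == 0 and agenda_items == 0:
            streak += 1
            if streak >= threshold:
                return True
        else:
            streak = 0
    return False


print(cadence_review_due([(0, 0), (2, 0), (0, 0), (0, 0)]))  # False
print(cadence_review_due([(3, 1), (0, 0), (0, 0), (0, 0)]))  # True
```

A session with attendees but no agenda resets the count, consistent with the standing-slot rule.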

Meeting invites are created from a project account, so any attendee can start and record a session.

The WG does not run office hours. Open Q&A happens in `#governance-wg` and at project-wide Core
Maintainer office hours.

Discord: `#governance-wg`

GitHub Discussions: `Meeting Notes - Governance WG` (category to be created during charter setup).
Discussions in the specification repository are reserved for meeting notes.

The WG keeps its notes, roadmap, and meeting information in the standard format expected of every
group.

## Deliverables & Success Metrics

### Active Work Items

| Item | Status | Target Date | Champion |
| - | - | - | - |
| Decision-recording convention: what is decided, who ratifies, where | Planning | 2027-01-31 | Sarah Novotny |
| Community values doc public under `docs/community/` | In progress | 2027-02-28 | Sarah Novotny |
| Code of Conduct reporting and handling path formalized | Planning | 2027-03-31 | TBD |
| Onboarding & mentorship culture doc | Planning | 2027-04-30 | TBD |
| "State of MCP Community" cadence + first published post | Planning | 2027-05-31 | TBD |
| "Ways to contribute beyond code" page | Planning | 2027-05-31 | TBD |

### Success Criteria

Horizons run from the charter approval date in the Changelog. The dates below were set assuming
approval in November 2026; the recorded approval date (2026-10-11) yields the same quarters.

**Six months (by 2027 Q2):**

* Decision-recording convention adopted and applied to at least 3 recorded meetings.
* Values doc landed in `docs/community/`, with at least 3 substantive community comments received on the draft beforehand.
* "Meeting Notes - Governance WG" Discussions category live; notes posted from every monthly working session held.
* Org-diversity invariant maintained throughout the term: no more than 2 Leads from any single organization.
* Lead attended the monthly Core Maintainer plus WG/IG leads meeting at least 4 times.

**Twelve months (by 2027 Q4):**

* Second "State of MCP Community" post published.
* The WG's onboarding & mentorship culture work cited in at least 3 contributor ladder tier promotions.
* WG advisory inputs to Core Maintainers documented in at least 1 contested governance decision.
* No session cancelled for lack of an agenda in the preceding 6 months, or a documented cadence change.

**Stretch (not required for "success", tracked):**

* Aggregated, anonymized Code of Conduct trend report received from the formalized CoC handling body, informing policy revision.

These criteria are deliberately conservative for v0.1 and may be revised as the group coalesces; revisions are tracked in the Changelog below.
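
The quarter labels on the horizons above can be checked against the approval date in the Changelog. This is a minimal sketch with hypothetical helper names, assuming calendar months and calendar quarters.

```python
import calendar
from datetime import date


def add_months(start: date, months: int) -> date:
    """Hypothetical helper: add calendar months, clamping to the month's last day."""
    year, month_index = divmod(start.year * 12 + (start.month - 1) + months, 12)
    month = month_index + 1
    day = min(start.day, calendar.monthrange(year, month)[1])
    return date(year, month, day)


def quarter(day: date) -> str:
    """Hypothetical helper. Assumption: calendar quarters (Q1 is January to March)."""
    return f"{day.year} Q{(day.month - 1) // 3 + 1}"


approved = date(2026, 10, 11)  # approval date recorded in the Changelog
for months in (6, 12):
    horizon = add_months(approved, months)
    print(months, horizon, quarter(horizon))
# 6 2027-04-11 2027 Q2
# 12 2027-10-11 2027 Q4
```

Under the same assumptions, the twelve-month date is also the latest end of the interim Lead term.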

## Charter Updates

This charter is a v0.1 document and is expected to be revised as the group coalesces. Updates
follow the [charter amendment](/community/working-interest-groups#amending-or-retiring-a-group)
process defined for all groups: proposal by a Lead or Core Maintainer, then approval by Core
Maintainers. Within the WG, amendment proposals need WG consensus before they go to Core
Maintainers. Editorial fixes (typos, broken links, rewordings that do not change meaning) may land
autonomously per the editorial/substantive distinction above. All amendments are recorded in the
Changelog below.

## Changelog

| Date | Change |
| - | - |
| 2026-05-06 | Initial charter |
| 2026-10-08 | Aligned with the WG/IG model from 2026-09 |
| 2026-10-11 | Charter approved by Core Maintainers |
| 2026-12-17 | Matched change routes and PR access to current policy |