# Infrastructure Charter
Source: https://modelcontextprotocol.io/community/working-groups/infrastructure

Charter for the MCP Infrastructure Working Group.

## Group Type

**Working Group**

## Mission Statement

The Infrastructure Working Group (WG) builds and maintains MCP's shared infrastructure and automation. It makes routine administration self-service for maintainers and contributors. Governance defines who can do what; the Infrastructure WG implements those decisions through standard tools and workflows.

## Scope

### In Scope

* **Access and accounts:** Organization invitations, team membership, permissions, and account provisioning. This includes letting authorized leads of MCP working groups invite contributors to the organization and manage access for their own groups. It also covers contributors who cannot yet open pull requests.
* **GitHub administration:** Creating and configuring repositories, managing teams and access, and automating common administrative tasks.
* **Group setup:** Setting up repositories, permissions, email, meetings, and other resources for approved MCP groups.
* **Meetings and communication:** Google Workspace accounts, aliases, mailing lists, calendars, scheduling, agendas, and notifications, plus Discord integrations and MCP bridges for important project events.
* **Shared services:** Improving MCP's [planning](https://plan.modelcontextprotocol.io), [voting](https://voting.modelcontextprotocol.io), and [meeting](https://meet.modelcontextprotocol.io) services with their current owners.
* **Hosting and publishing:** Websites, documentation hosting, CI/CD, deployment, package publishing access, domains, DNS, and certificates.
* **Supporting resources:** Compute, storage, credentials, and other infrastructure MCP needs now or adopts later.
* **Maintenance:** Monitoring, upgrades, recovery, ownership changes, and removal of unused resources.
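
The group-scoped rule under **Access and accounts** can be sketched as a check that runs before any invitation is sent. This is a minimal illustration, not the WG's tooling: the `Group` record, the `plan_add_member` helper, and all group and user names are hypothetical, and it assumes governance has already decided who counts as an authorized lead.

```python
from dataclasses import dataclass, field


@dataclass
class Group:
    """Hypothetical record for a working group; field names are illustrative."""

    name: str
    authorized_leads: set[str]  # Decided by governance; this code only reads it.
    members: set[str] = field(default_factory=set)


def plan_add_member(
    actor: str, group: Group, contributor: str, org_members: set[str]
) -> list[str]:
    """Hypothetical helper: list the steps needed to add a contributor to a group."""
    # Leads may manage access for their own groups only.
    if actor not in group.authorized_leads:
        raise PermissionError(f"{actor} is not an authorized lead of {group.name}")

    steps = []
    # Contributors outside the organization need an invitation first.
    if contributor not in org_members:
        steps.append(f"invite {contributor} to the organization")
    if contributor not in group.members:
        steps.append(f"add {contributor} to {group.name}")
    return steps


# Placeholder names for illustration only.
example_wg = Group("example-wg", authorized_leads={"lead-a"})
steps = plan_add_member("lead-a", example_wg, "newcomer", org_members={"lead-a"})
print(steps)
# ['invite newcomer to the organization', 'add newcomer to example-wg']
```

Returning a list of steps instead of applying them directly is one way to keep the policy check separate from the systems that carry out the change.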

The Infrastructure WG should start by closing gaps and automating repeated manual work. Infrastructure that works well should stay in place. Changes to an existing setup or its ownership should be agreed with its owners.

The Infrastructure WG should build on existing repositories and tools. Shared workflows should make resources easy to create, manage, and remove. Configuration and changes should be recorded so they can be reviewed and reproduced.
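
One common way to make changes reviewable and reproducible is to record the desired state and compare it with the current state before applying anything. The sketch below assumes that approach; the charter does not prescribe it. The `plan_changes` helper, the `owner` and `visibility` fields, the `infrastructure-wg` owner label, and the resource names are all hypothetical.

```python
# Assumption: each resource is a dict of settings that includes an "owner" key.
Resources = dict[str, dict[str, str]]
INFRA_WG = "infrastructure-wg"  # Hypothetical owner label.


def plan_changes(desired: Resources, current: Resources) -> dict[str, list[str]]:
    """Hypothetical helper: diff recorded configuration against what exists."""
    create = sorted(desired.keys() - current.keys())
    remove = sorted(current.keys() - desired.keys())
    update = sorted(
        name
        for name in desired.keys() & current.keys()
        if desired[name] != current[name]
    )
    # Updating or removing a resource another team owns needs that team's agreement.
    needs_agreement = sorted(
        name for name in update + remove if current[name]["owner"] != INFRA_WG
    )
    return {
        "create": create,
        "update": update,
        "remove": remove,
        "needs_owner_agreement": needs_agreement,
    }


# Placeholder resources for illustration only.
current = {
    "repo-a": {"owner": "team-a", "visibility": "private"},
    "repo-old": {"owner": INFRA_WG, "visibility": "public"},
}
desired = {
    "repo-a": {"owner": "team-a", "visibility": "public"},
    "repo-new": {"owner": INFRA_WG, "visibility": "public"},
}
plan = plan_changes(desired, current)
print(plan["needs_owner_agreement"])  # ['repo-a']
```

A plan like this could be attached to a pull request so reviewers and owners see creations, updates, and removals before they happen.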

### Out of Scope

* Setting governance policy, deciding who holds a role, or changing approval requirements.
* Setting voting rules, moderation policy, or communications policy.
* Protocol and SDK design, release decisions, website content, and other groups' roadmaps.
* Taking over services or requiring migrations without agreement from their owners.
* Infrastructure for individuals, companies, or third-party MCP deployments.

### Related Groups

* **SDK WG and SDK maintainers:** The Infrastructure WG provides shared tools for repository setup, access, CI, and publishing. SDK maintainers keep responsibility for their SDKs and releases.
* **Other WGs and Interest Groups (IGs):** The Infrastructure WG provides tools for group setup, membership, communication, and infrastructure. Each group keeps responsibility for its work and services.

## Leadership

| Role | Name | Organization | GitHub | Term |
| - | - | - | - | - |
| Lead | David Soria Parra (DSP) | Anthropic | [@dsp](https://github.com/dsp), [@dsp-ant](https://github.com/dsp-ant) | Initial |
| Lead | Den Delimarsky | Anthropic | [@localden](https://github.com/localden) | Initial |
| Lead | Sambhav Kothari | Bloomberg | [@sambhav](https://github.com/sambhav) | Initial |

## Authority & Decision Rights

This table covers decisions about the Infrastructure WG's own work.

| Decision Type | Authority Level |
| - | - |
| Meeting logistics and scheduling | Infrastructure WG Leads (autonomous) |
| Infrastructure WG priorities | Infrastructure WG Leads (autonomous) |
| Infrastructure and automation design within scope | Infrastructure WG consensus |
| Routine maintenance of Infrastructure WG-owned infrastructure | Infrastructure maintainers, within agreed policy |
| Changes to another team's infrastructure | Agreement with the responsible owners |
| Infrastructure WG scope expansion | Core Maintainer approval required |
| Infrastructure WG Member approval | Infrastructure WG Member sponsors |
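
If automation needs to route a request to the right approvers, the table could be encoded as a lookup. In this sketch the authority levels come from the table, while the short keys and the `required_authority` helper are hypothetical. It also assumes that maintenance on infrastructure the WG does not own counts as a change to another team's infrastructure.

```python
# Keys are hypothetical shorthand; values are the authority levels in the table.
AUTHORITY = {
    "meeting_logistics": "Infrastructure WG Leads (autonomous)",
    "priorities": "Infrastructure WG Leads (autonomous)",
    "design_in_scope": "Infrastructure WG consensus",
    "routine_maintenance": "Infrastructure maintainers, within agreed policy",
    "other_team_change": "Agreement with the responsible owners",
    "scope_expansion": "Core Maintainer approval required",
    "member_approval": "Infrastructure WG Member sponsors",
}


def required_authority(decision: str, wg_owns_resource: bool = True) -> str:
    """Hypothetical helper: return who decides, rejecting unlisted decision types."""
    # Assumption: maintenance on another team's resource is that team's change.
    if decision == "routine_maintenance" and not wg_owns_resource:
        decision = "other_team_change"
    if decision not in AUTHORITY:
        raise ValueError(f"No authority defined for {decision!r}")
    return AUTHORITY[decision]


print(required_authority("routine_maintenance", wg_owns_resource=False))
# Agreement with the responsible owners
```

Rejecting unlisted decision types keeps the tool from assigning an authority level the table does not define.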

## Membership

The initial Leads are listed above. The Infrastructure WG will record additional members and their participation levels as they join. Access is managed in [modelcontextprotocol/access](https://github.com/modelcontextprotocol/access).

## Operations

The Infrastructure WG tracks tasks as GitHub issues in the relevant repositories. A shared GitHub Project board will track priorities, owners, status, and target dates, and will be linked here once created. Contributors can take on tasks based on their availability.

| Meeting | Frequency | Duration | Purpose |
| - | - | - | - |
| Working session | As needed initially | To be agreed | Review priorities, designs, and ongoing work |

Coordination starts in the Infrastructure Working Group discussion on MCP's Discord. Links to the Infrastructure WG channel and meeting notes will be added once confirmed. Meetings will be published at [meet.modelcontextprotocol.io](https://meet.modelcontextprotocol.io).

The [Working and Interest Groups governance rules](/community/working-interest-groups) apply.

## Deliverables & Success Metrics

### Active Work Items

The Infrastructure WG's deliverables are working infrastructure, automation repositories, and documentation for using and maintaining them. Initial work should build on [modelcontextprotocol/access](https://github.com/modelcontextprotocol/access) and the existing service repositories.

The first priorities come from the founding discussion: access and account provisioning, organization invitations, planning and voting tools, meetings, Discord notifications, and MCP bridges. Tasks, owners, dates, and progress will be tracked on the board. The initial deliverables are:

* Let authorized leads of MCP working groups invite contributors to the organization and manage access for their own groups
* Improve account, email, and permission provisioning
* Improve planning, voting, and meeting services
* Automate meeting setup, calendars, agendas, and notifications
* Add Discord notifications and MCP bridge support for important events
* Automate group setup and routine repository administration
* Provide shared workflows for hosting, deployment, DNS, and supporting resources
* Document existing infrastructure, its owners, and remaining manual tasks

### Success Criteria

* Maintainers and contributors can complete routine administrative tasks through self-service workflows, with approvals defined by project governance.
* Routine requests take less time and require fewer manual steps. The Infrastructure WG measures time and manual steps before and after automation.
* The same roles and approval rules are applied consistently across supported systems.
* Maintainers use shared workflows for common tasks. The Infrastructure WG tracks adoption and failures.
* Resources managed by the Infrastructure WG have a named owner, recorded configuration, and instructions for maintenance, recovery, and removal.
* Automation supports access changes, ownership transfers, and cleanup as well as initial setup. Steps that still need manual action are documented.
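
The criterion on managed resources lends itself to an automated check. The following is a minimal sketch, assuming each resource has an inventory record; the field names, the `missing_fields` helper, and the sample values are hypothetical rather than an agreed schema.

```python
# Hypothetical field names, one per item the criterion requires.
REQUIRED_FIELDS = (
    "owner",
    "configuration",
    "maintenance_docs",
    "recovery_docs",
    "removal_docs",
)


def missing_fields(inventory: dict[str, dict[str, str]]) -> dict[str, list[str]]:
    """Hypothetical helper: map each incomplete resource to the fields it lacks."""
    report = {}
    for name, record in inventory.items():
        # An absent, empty, or whitespace-only value counts as missing.
        gaps = [f for f in REQUIRED_FIELDS if not record.get(f, "").strip()]
        if gaps:
            report[name] = gaps
    return report


# Placeholder inventory for illustration only.
inventory = {
    "service-a": {f: "recorded" for f in REQUIRED_FIELDS},
    "service-b": {
        "owner": "team-b",
        "configuration": "recorded",
        "maintenance_docs": "recorded",
        "recovery_docs": " ",
    },
}
report = missing_fields(inventory)
print(report)  # {'service-b': ['recovery_docs', 'removal_docs']}
```

Run in CI, an empty report would indicate that every listed resource has all required fields filled in, though it says nothing about whether the linked instructions are current.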

## Changelog

| Date | Change |
| - | - |
| 2026-09-22 | Initial draft with David Soria Parra, Sambhav Kothari, and Den Delimarsky as Leads. |