# Inspector V2 Working Group Charter
Source: https://modelcontextprotocol.io/community/working-groups/inspector-v2

Charter for the Inspector V2 Working Group, a Working Group of the Model Context Protocol community.

## Group Type

Working Group

## Mission Statement

The Inspector V2 Working Group is building Inspector V2, a web-based MCP inspector redesigned from the ground up for maintainability and reliability. The group delivers a shared Inspector Core architecture that maximizes code reuse across the Web, CLI, and TUI implementations, together with a comprehensive testing apparatus. The effort requires collaboration among maintainers because it spans UI, protocol tooling, and test infrastructure, which no single maintainer owns today.

## Scope

### In Scope

* The `modelcontextprotocol/inspector` repository, including:
  * **Inspector Core**: a new shared-code architecture that provides common MCP and protocol interfaces for all Inspector front-ends.
  * **Web Inspector UI**: browser-based inspector built on Mantine and TypeScript.
  * **CLI Inspector**: command-line interface built on Inspector Core.
  * **TUI Inspector**: terminal UI built on Inspector Core.
  * **Testing apparatus**: shared test harnesses, fixtures, and integration tests across all Inspector surfaces.
* Migration of the existing Inspector from `main` to a `v1.x` maintenance branch, and its deprecation.
* Adoption of MCP TypeScript SDK V2 inside Inspector Core once available.

### Out of Scope

* The core MCP specification.
* MCP SDK maintenance (TypeScript, Python, or any other language SDK).
* MCP server implementations.

### Related Groups

* **SDK WG** — Inspector Core consumes the TypeScript SDK; coordination required for SDK V2 adoption.
* **MCP Apps WG** — shared surface area around client/app ergonomics and inspection workflows.
* **[Authorization IG](/community/interest-groups/auth)** — authentication flows exercised by Inspector when connecting to protected servers.
* **Registry WG** — discovery and metadata surfaces that Inspector presents to users.

## Leadership

| Role | Name | Organization | GitHub | Term |
| - | - | - | - | - |
| WG Lead | Cliff Hall | Futurescale | [@cliffhall](https://github.com/cliffhall) | Ongoing |
| WG Lead | Ola Hungerford | Nordstrom | [@olaservo](https://github.com/olaservo) | Ongoing |
| WG Lead | Bob Dickinson | TeamSpark.ai | [@BobDickinson](https://github.com/BobDickinson) | Ongoing |

## Authority & Decision Rights

| Decision Type | Authority Level |
| - | - |
| Meeting logistics & scheduling | WG Leads (autonomous) |
| Proposal prioritization within WG | WG Leads (autonomous) |
| SEP triage & closure (in scope) | WG Leads (autonomous, with documented rationale) |
| Technical design within scope | WG consensus |
| Spec changes (additive) | WG consensus → Core Maintainer approval |
| Spec changes (breaking/fundamental) | WG consensus → Core Maintainer approval + wider review |
| Scope expansion | Core Maintainer approval required |
| WG Member approval | WG Member sponsors |

## Membership

| Name | Organization | GitHub | Discord | Level |
| - | - | - | - | - |
| Cliff Hall | Futurescale | [@cliffhall](https://github.com/cliffhall) | seaofarrows | Maintainer |
| Ola Hungerford | Nordstrom | [@olaservo](https://github.com/olaservo) | olaservo | Maintainer |
| Bob Dickinson | TeamSpark.ai | [@BobDickinson](https://github.com/BobDickinson) | rddthree | Maintainer |
| Tobin South | Anthropic | [@tobinsouth](https://github.com/tobinsouth) | tobinsouth | Member |

## Operations

| Meeting | Frequency | Duration | Purpose |
| - | - | - | - |
| Working Session | Weekly, Wednesdays 11:00 America/New_York | 60 minutes | Technical discussion, proposal review |

Meetings are held at [meet.modelcontextprotocol.io/tag/inspector-v2-wg](https://meet.modelcontextprotocol.io/tag/inspector-v2-wg). Agendas are posted at least 7 days in advance per current MCP meeting policy. Meeting notes are published to the [Meeting Notes — Inspector V2 WG](https://github.com/modelcontextprotocol/modelcontextprotocol/discussions/categories/meeting-notes-inspector-v2-wg) discussion category in the `modelcontextprotocol/modelcontextprotocol` repository.

**Communication channels**

* Primary channel: `#inspector-v2-wg` on the MCP Discord.
* Async discussion: GitHub Discussions in `modelcontextprotocol/inspector`.
* Quarterly updates: posted to the WG's GitHub Discussions category.

## Deliverables & Success Metrics

### Active Work Items

| Work Item | Status | Owner(s) |
| - | - | - |
| Web Inspector UI (Mantine / TypeScript): "dumb" (presentational) components wired to real MCP/Inspector Core interfaces | In Progress | Cliff Hall, Ola Hungerford |
| Inspector Core shared-code architecture | In Progress | Bob Dickinson |
| CLI Inspector and TUI Inspector | In Progress | Bob Dickinson |
| Migration of existing Inspector on `main` to `v1.x` maintenance branch | Planning | WG Leads |
| Testing apparatus across Core, Web, CLI, and TUI | Planning | WG Leads |
| Inspector Core adoption of MCP TypeScript SDK V2 | Blocked (gated by the TypeScript SDK WG) | Bob Dickinson |

### Success Criteria

1. **End of Q1** — Web UI complete with "dumb" components wired to real MCP/Inspector Core interfaces.
2. **End of Q1** — Inspector Core architecture finalized.
3. **End of Q2** — Inspector Core merged to `v2/main` and working end-to-end with the Web UI.
4. **End of Q2** — CLI and TUI Inspectors merged to `v2/main` and working end-to-end with Inspector Core.
5. **End of Q2** — Existing Inspector on `main` moved to the `v1.x` branch and officially deprecated.
6. **End of Q2** — New Inspector family (Web, CLI, TUI) published and generally available.
7. **End of Q3** — Inspector Core running on MCP TypeScript SDK V2 (gated by the TypeScript SDK WG's delivery schedule).

## Changelog

| Date | Change | Author |
| - | - | - |
| 2026-04-11 | Initial charter adopted for SEP-2149 compliance. | Cliff Hall (Co-Lead) |