# Interceptors Charter
Source: https://modelcontextprotocol.io/community/working-groups/interceptors

Charter for the MCP Interceptors Working Group.

## Group Type

**Working Group**

## Mission Statement

The Interceptors Working Group (WG) exists to standardize how context operations are intercepted, validated, and transformed at key points in the agentic lifecycle. This covers MCP-defined operations such as tool invocations, resource access, prompt handling, sampling, and elicitation, as well as any other operation that shapes agent context, including LLM completions and custom application-specific workflows.

The ecosystem is accumulating sidecars, proxies, and gateways that handle cross-cutting concerns but are largely neither reusable nor interoperable, creating an M × N integration problem.

The WG will produce specification extensions and reference implementations that define interceptors as a new MCP primitive with two types: validators, which inspect a payload and return a pass/fail decision, and mutators, which transform context payloads. Both types will be discoverable and invocable through MCP's existing JSON-RPC patterns across deployment models, including in-process, sidecar, and remote service.
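
To make the validator/mutator distinction concrete, here is a minimal sketch of the two types applied to the parameters of a tool call. All class and method names (`Decision`, `Validator`, `Mutator`, `RequireArguments`, `RedactEmails`), the `send_note` tool, and the email pattern are hypothetical. They are assumptions for illustration, not the interface the SEP defines.

```python
import re
from dataclasses import dataclass
from typing import Any, Protocol

Payload = dict[str, Any]


@dataclass(frozen=True)
class Decision:
    """Hypothetical pass/fail result returned by a validator."""
    passed: bool
    reason: str = ""


class Validator(Protocol):
    """Hypothetical interface: inspect a payload and return a decision."""
    def validate(self, event: str, payload: Payload) -> Decision: ...


class Mutator(Protocol):
    """Hypothetical interface: return a transformed payload."""
    def mutate(self, event: str, payload: Payload) -> Payload: ...


class RequireArguments:
    """Hypothetical validator: fails when a named argument is absent."""

    def __init__(self, *names: str) -> None:
        self.names = names

    def validate(self, event: str, payload: Payload) -> Decision:
        arguments = payload.get("arguments", {})
        missing = [name for name in self.names if name not in arguments]
        if missing:
            return Decision(False, "missing arguments: " + ", ".join(missing))
        return Decision(True)


class RedactEmails:
    """Hypothetical mutator: masks email-like text in top-level string arguments."""

    # Assumption: a deliberately simple pattern, not a complete PII detector.
    EMAIL = re.compile(r"[\w.+-]+@[\w-]+(?:\.[\w-]+)+")

    def mutate(self, event: str, payload: Payload) -> Payload:
        arguments = {
            key: self.EMAIL.sub("[REDACTED]", value) if isinstance(value, str) else value
            for key, value in payload.get("arguments", {}).items()
        }
        # Build a new dict so the caller's payload is left untouched.
        return {**payload, "arguments": arguments}


# "send_note" is a hypothetical tool name.
call = {"name": "send_note", "arguments": {"body": "Contact ada@example.com today"}}
validator: Validator = RequireArguments("body")
mutator: Mutator = RedactEmails()

decision = validator.validate("tools/call", call)
redacted = mutator.mutate("tools/call", call)
print(decision.passed)                # True
print(redacted["arguments"]["body"])  # Contact [REDACTED] today
```

In this sketch the return types carry the distinction: a validator can only report a decision, while a mutator hands back a replacement payload.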

## Scope

### In Scope

* **Specification Work**: SEPs defining the interceptor primitive, covering validator and mutator types, lifecycle event hooks for MCP operations (tool calls, resource reads, prompt gets, sampling, elicitation) that are extensible to non-MCP context operations (LLM completions, custom workflows), a trust-boundary-aware execution model, priority-based chain ordering, and audit mode semantics.
* **Reference Implementations**: Multi-language SDK libraries for building interceptors, sample interceptors (PII redaction, schema validation, audit logging), a common interceptor sidecar/proxy runtime, and a CLI client for interceptor invocation and testing.
* **Cross-Cutting Concerns**: Transport-level interception points, gateway-based deployment patterns, and interplay with routing and policy layers (see Related Groups).
* **Documentation**: Specification sections covering interceptor authoring, deployment models (in-process, sidecar, remote service), chain configuration, and guidance for migrating from ad hoc middleware.

### Out of Scope

* Client-specific hook implementation details (e.g., Claude Code's internal hook execution engine); the WG standardizes the protocol-level interface, not host internals.
* Transport-layer wire format or session model changes (owned by the Transports WG).
* General-purpose middleware or proxy infrastructure beyond what the MCP protocol requires.

### Related Groups

* **[Transports WG](/community/working-groups/transports)**: Interceptors operate on MCP message flows whose delivery behavior depends on the transport, so coordination is needed on transport-level interception points.
* **Gateways IG**: Gateways are a key deployment model for interceptors, so coordination is needed on gateway-based interceptor patterns and on shared concerns around routing, policy, and observability.

## Leadership

| Role | Name | Organization | GitHub | Term |
| - | - | - | - | - |
| Lead | Sambhav Kothari | Bloomberg | [@sambhav](https://github.com/sambhav) | Initial |
| Lead | Peder Holdgaard Pedersen | Saxo Bank | [@PederHP](https://github.com/PederHP) | Initial |
| Lead | Kurt Degiorgio | Bloomberg | [@degiorgio](https://github.com/degiorgio) | Initial |
| Lead | Uk-Jae Jeong | Bloomberg | [@jeongukjae](https://github.com/jeongukjae) | Initial |
| Lead | Ola Hungerford | Nordstrom | [@olaservo](https://github.com/olaservo) | Initial |

## Authority & Decision Rights

| Decision Type | Authority Level |
| - | - |
| Meeting logistics & scheduling | WG Leads (autonomous) |
| Proposal prioritization within WG | WG Leads (autonomous) |
| SEP triage & closure (in scope) | WG Leads (autonomous, with documented rationale) |
| Technical design within scope | WG consensus |
| Spec changes (additive) | WG consensus → Core Maintainer approval |
| Spec changes (breaking/fundamental) | WG consensus → Core Maintainer approval + wider review |
| Scope expansion | Core Maintainer approval required |
| WG Member approval | WG Member sponsors |

## Operations

| Meeting | Frequency | Duration | Purpose |
| - | - | - | - |
| Working Session | Biweekly | 60 minutes | Technical discussion, proposal review |

## Resources

* Experimental extension repository: [modelcontextprotocol/experimental-ext-interceptors](https://github.com/modelcontextprotocol/experimental-ext-interceptors)
* Motivation: [SEP-1763](https://github.com/modelcontextprotocol/modelcontextprotocol/issues/1763)

## Deliverables & Success Metrics

### Active Work Items

| Item | Status | Target Date | Champion |
| - | - | - | - |
| SEP-1763: Interceptors | Draft | | TBD |
| Sample interceptors (PII redaction, schema validation, audit logging) | In Progress | | TBD |
| Common interceptor sidecar runtime | Ideating | | TBD |
| CLI client for interceptor invocation and testing | Ideating | | TBD |
| Reference implementation in Go SDK | In Progress | | TBD |
| Reference implementation in C# SDK | In Progress | | TBD |

### Success Criteria

* An accepted SEP defining the interceptor primitive (validators, mutators), lifecycle event hooks, and trust-boundary-aware chain execution.
* Reference implementations in at least two Tier-1 SDKs (Go, C#).
* A common interceptor sidecar runtime enabling platform teams to deploy interceptors without modifying individual MCP servers.
* CLI tooling for interceptor invocation and testing.
* Demonstrated interoperability across deployment models (in-process, sidecar, remote service).
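
One way to read the interoperability criterion is that the same interceptor yields the same result whether it is called in-process or over JSON-RPC. The sketch below checks that for a single mutator. The method name `example/invokeInterceptor`, its `name` and `payload` parameters, and the `drop-token` mutator are hypothetical placeholders, and a direct function call stands in for the network hop to a sidecar or remote service.

```python
import json
from typing import Any, Callable

Payload = dict[str, Any]

# Hypothetical method name, not defined by MCP.
METHOD = "example/invokeInterceptor"


def drop_token(payload: Payload) -> Payload:
    """Hypothetical mutator: remove a top-level 'token' field."""
    return {key: value for key, value in payload.items() if key != "token"}


REGISTRY: dict[str, Callable[[Payload], Payload]] = {"drop-token": drop_token}


def invoke_in_process(name: str, payload: Payload) -> Payload:
    """In-process deployment: call the interceptor directly."""
    return REGISTRY[name](payload)


def serve(raw: str) -> str:
    """Sidecar or remote side: answer one JSON-RPC 2.0 request."""
    request = json.loads(raw)
    reply: dict[str, Any] = {"jsonrpc": "2.0", "id": request["id"]}
    params = request.get("params", {})
    if request["method"] != METHOD:
        reply["error"] = {"code": -32601, "message": "Method not found"}
    elif params.get("name") not in REGISTRY or "payload" not in params:
        reply["error"] = {"code": -32602, "message": "Invalid params"}
    else:
        reply["result"] = {"payload": REGISTRY[params["name"]](params["payload"])}
    return json.dumps(reply)


def invoke_remote(name: str, payload: Payload, send: Callable[[str], str]) -> Payload:
    """Client side: 'send' stands in for whatever transport is in use."""
    request = {"jsonrpc": "2.0", "id": 1, "method": METHOD,
               "params": {"name": name, "payload": payload}}
    reply = json.loads(send(json.dumps(request)))
    if "error" in reply:
        raise RuntimeError(reply["error"]["message"])
    return reply["result"]["payload"]


sample = {"query": "status", "token": "secret"}
local = invoke_in_process("drop-token", sample)
remote = invoke_remote("drop-token", sample, send=serve)
print(local == remote)  # True
```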

## Changelog

| Date | Change |
| - | - |
| 2026-04-21 | Initial charter |