# Working Groups Overview
Source: https://modelcontextprotocol.io/community/working-groups/overview

Current MCP working groups, their leads, channels, and focus.

Working groups deliver concrete outcomes such as Specification Enhancement Proposals (SEPs), extensions, and code. Each runs under a charter that sets its scope, leads, and operations. This page lists the active working groups. The [Working groups and interest groups](/community/working-interest-groups) page explains how groups work and how to join or form one, and the [charter template](/community/charter-template) explains how to submit a charter.

| Working group | Leads | Discord | Focus |
| - | - | - | - |
| [Apps](/community/working-groups/apps) | [Ido Salomon](https://github.com/idosal), [Liad Yosef](https://github.com/liady), [Olivier Chafik](https://github.com/ochafik) | `#mcp-apps-wg` | Official extension for interactive user interfaces over MCP |
| [Core Primitives](/community/working-groups/core-primitives) | [Kurtis Van Gent](https://github.com/kurtisvg), [David Soria Parra](https://github.com/dsp-ant) | `#core-primitives-wg` | Tool result shape, stability, and audience under the roadmap's Improved Primitives area |
| [File Uploads](/community/working-groups/file-uploads) | [Den Delimarsky](https://github.com/localden) | `#file-uploads-wg` | Declaring file inputs for tools and elicitation so hosts can offer native file pickers |
| [Filesystems](/community/working-groups/filesystems) | [Sambhav Kothari](https://github.com/sambhav), [Ola Hungerford](https://github.com/olaservo), [Daniel Temesgen](https://github.com/DanielTemesgen) | `#filesystems-wg` | Aligning MCP Resources with general filesystem semantics |
| [Governance](/community/working-groups/governance) | [Sarah Novotny](https://github.com/sarahnovotny) | `#governance-wg` | Refining, documenting, and stewarding MCP governance processes and community values |
| [Infrastructure](/community/working-groups/infrastructure) | [David Soria Parra](https://github.com/dsp-ant), [Den Delimarsky](https://github.com/localden), [Sambhav Kothari](https://github.com/sambhav) | Not listed yet | Shared project infrastructure and automation that makes routine administration self-service |
| [Inspector V2](/community/working-groups/inspector-v2) | [Cliff Hall](https://github.com/cliffhall), [Ola Hungerford](https://github.com/olaservo), [Bob Dickinson](https://github.com/BobDickinson) | `#inspector-v2-wg` | A new web-based MCP inspector with a shared core across Web, CLI, and TUI |
| [Interceptors](/community/working-groups/interceptors) | [Sambhav Kothari](https://github.com/sambhav), [Peder Holdgaard Pedersen](https://github.com/PederHP), [Kurt Degiorgio](https://github.com/degiorgio), [Uk-Jae Jeong](https://github.com/jeongukjae), [Ola Hungerford](https://github.com/olaservo) | Not listed yet | Standardizing how context operations are intercepted, validated, and transformed |
| [Progressive Disclosure](/community/working-groups/progressive-disclosure) | [Tapan Chugh](https://github.com/chughtapan), [Sam Morrow](https://github.com/SamMorrowDrums) | `#progressive-disclosure-wg` | Exploring how MCP primitives might be organized beyond flat lists |
| [Registry](/community/working-groups/registry) | [Radoslav Dimitrov](https://github.com/rdimitrov) | `#registry-dev` | Building and maintaining the official MCP Registry and its server metadata ecosystem |
| [SDK](/community/working-groups/sdk) | [Felix Weinberger](https://github.com/felixweinberger) | `#general-sdk-dev` | Keeping the official SDKs consistent, conformant, and current with the specification |
| [Server Card](/community/working-groups/server-card) | [David Soria Parra](https://github.com/dsp-ant), [Sam Morrow Drums](https://github.com/SamMorrowDrums) | `#server-card-wg` | Discovery of MCP servers through a standardized Server Card document |
| [Skills Over MCP](/community/working-groups/skills-over-mcp) | [Ola Hungerford](https://github.com/olaservo), [Peter Alexander](https://github.com/poita), [Sambhav Kothari](https://github.com/sambhav) | `#skills-over-mcp-wg` | How agent skills are discovered, distributed, and consumed through MCP |
| [Tasks and Events](/community/working-groups/tasks-events) | [Clare Liguori](https://github.com/clareliguori), [Peter Alexander](https://github.com/poita), [Luca Chang](https://github.com/LucaButBoring), [Caitie McCaffrey](https://github.com/CaitieM20) | Not listed yet | Continuing development of Tasks and defining how servers push state-change notifications |
| [Transports](/community/working-groups/transports) | [Kurtis Van Gent](https://github.com/kurtisvg), [Shaun Smith](https://github.com/evalstate) | `#transports-wg` | Evolving transport bindings and transport-adjacent protocol architecture |