# Progressive Disclosure Charter
Source: https://modelcontextprotocol.io/community/working-groups/progressive-disclosure

Charter for the MCP Progressive Disclosure Working Group.

## Group Type

**Working Group**

## Mission Statement

The Progressive Disclosure Working Group explores how MCP primitives (Tools, Resources, Prompts, Tasks) might be organized beyond the flat lists the protocol maintains, and how such organization might benefit both MCP servers and clients. The group documents the diverse requirements of clients, servers, and gateways, supports reference extensions for varied organization strategies, and feeds recommendations into the [SEP process](/community/sep-guidelines) rather than picking a single canonical pattern early.

## Scope

### In Scope

* **Requirements gathering**: documenting use cases and constraints
* **Pattern exploration**: testing and evaluating approaches to organizing primitives
* **Proofs of concept**: maintaining a shared repository of reference implementations and experimental findings

### Out of Scope

* **Approving spec changes**: this WG does not have authority to approve protocol changes; recommendations flow through the SEP process
* **Implementation mandates**: the group can document patterns but cannot require specific client or server behavior

### Related Groups

* **[Tool Annotations IG](/community/interest-groups/tool-annotations)** - annotation-based filtering and selection of primitives intersects with how primitives are organized and surfaced
* **[Skills Over MCP WG](/community/working-groups/skills-over-mcp)** - maintains the published [Skills extension](/extensions/skills/overview); skill discovery and progressive disclosure overlap with grouping

## Problem Statement

Flat lists of MCP primitives can grow long and cumbersome, which causes several problems. Many of these problems are within this group's scope, but some are not.

**Within Scope**

* **Context overload** - when loaded into an LLM's context, a long primitive list can overwhelm the model, leading to confusion and poor primitive selection
* **Inefficient operations** - long lists in the context consume many tokens, which increases processing cost and response latency
* **Poor developer experience** - without tools for organizing them, primitives are harder to manage and maintain
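
The token cost behind the first two problems can be estimated with simple arithmetic. The following is a minimal sketch, assuming every tool definition costs the same number of tokens and that a client can load short group summaries before any full definitions. The function names and all numbers are hypothetical placeholders, not measurements.

```python
# Hypothetical cost model: assumes a uniform token cost per definition.
def flat_tokens(n_tools: int, tokens_per_tool: int) -> int:
    """Context cost when every tool definition is loaded up front."""
    return n_tools * tokens_per_tool


def disclosed_tokens(
    n_groups: int, tokens_per_summary: int, tools_loaded: int, tokens_per_tool: int
) -> int:
    """Context cost when all summaries are loaded, plus only some definitions."""
    return n_groups * tokens_per_summary + tools_loaded * tokens_per_tool


# Placeholder inputs: 200 tools split into 10 groups of 20.
print(flat_tokens(200, 150))               # 30000
print(disclosed_tokens(10, 30, 20, 150))   # 3300  (one group opened)
print(disclosed_tokens(10, 30, 200, 150))  # 30300 (every group opened)
```

Under these assumptions the saving depends on how little the client ends up loading: opening every group costs slightly more than the flat list. The model also ignores the extra round trips that disclosure may add.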

**Beyond Scope**

* **Organization for security** - organizing and disclosing primitives to clients based on their privilege level is an important problem but beyond this group's mandate
* **Organizing MCP servers** - server discovery and registry schema decisions belong to the [Registry WG](/community/working-groups/registry), with skill-distribution requirements contributed by the Skills Over MCP WG

## Goals

1. **Documenting requirements and experiences** - document the diverse requirements of the clients, servers, and gateways that implement organization extensions. We will **not** seek consensus early on; instead, we aim to document the trade-offs based on feedback from real-world experience.
2. **Reference extensions** - many possible organization mechanisms are emerging, and it may be too early to select one canonical pattern. Different servers are implementing similar features, but the lack of standardization limits clients' ability to use them effectively. This group will support reference extensions for varied organization strategies, e.g., grouping, tool-search, and code-mode.
3. **Evangelizing standards** - invite feedback from developers and maintainers of large MCP servers and clients, and encourage them to migrate from bespoke implementations to standardized extensions.
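
To make one of these strategies concrete, here is a minimal sketch of grouping, assuming a server first exposes group summaries and reveals tools only after a group is enabled. `Tool`, `Group`, `GroupedCatalog`, their methods, and the sample tools are all hypothetical; they are not part of MCP, an SDK, or any extension from this group.

```python
from dataclasses import dataclass, field


# All names below are hypothetical and for illustration only.
@dataclass(frozen=True)
class Tool:
    name: str
    description: str


@dataclass(frozen=True)
class Group:
    summary: str
    tools: tuple[Tool, ...]


@dataclass
class GroupedCatalog:
    groups: dict[str, Group]
    enabled: set[str] = field(default_factory=set)

    def list_groups(self) -> dict[str, str]:
        """First disclosure step: group names and short summaries only."""
        return {name: group.summary for name, group in self.groups.items()}

    def enable(self, name: str) -> None:
        """Second disclosure step: opt in to one group's tools."""
        if name not in self.groups:
            raise KeyError(f"unknown group: {name}")
        self.enabled.add(name)

    def visible_tools(self) -> list[Tool]:
        """Tools from enabled groups, keyed by name so shared tools appear once."""
        seen: dict[str, Tool] = {}
        for name, group in self.groups.items():
            if name in self.enabled:
                for tool in group.tools:
                    seen.setdefault(tool.name, tool)
        return list(seen.values())


catalog = GroupedCatalog({
    "issues": Group("Track work items", (Tool("create_issue", "Open an issue"),)),
    "chat": Group("Team messaging", (Tool("send_message", "Post a message"),)),
})
catalog.enable("issues")
print([tool.name for tool in catalog.visible_tools()])  # ['create_issue']
```

In this sketch any caller can enable any group, so grouping only shortens the visible list and is not an access control.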

## Organization Strategies

See [Approaches](https://github.com/modelcontextprotocol/progressive-disclosure-wg/blob/main/docs/approaches.md) for detailed descriptions of each strategy, including prior art, examples, and discussion links.
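
As a rough illustration of the tool-search strategy, the following minimal sketch returns only the tools that match a query instead of the full list. It assumes plain keyword overlap as the ranking method, chosen here for brevity; `search_tools`, its parameters, and the sample tools are hypothetical and are not taken from the Approaches document.

```python
import re

# Hypothetical catalog: tool name -> description.
TOOLS = {
    "create_issue": "Open a new issue in a repository",
    "list_issues": "List open issues in a repository",
    "send_message": "Post a message to a chat channel",
}


def _terms(text: str) -> set[str]:
    """Lowercase alphanumeric words; underscores act as separators."""
    return set(re.findall(r"[a-z0-9]+", text.lower()))


def search_tools(tools: dict[str, str], query: str, limit: int = 3) -> list[str]:
    """Hypothetical helper: rank tools by the number of words shared with the query."""
    wanted = _terms(query)
    scored = [
        (len(wanted & _terms(f"{name} {description}")), name)
        for name, description in tools.items()
    ]
    # Drop non-matches, then sort by score (descending) and name for stable ties.
    ranked = sorted((s for s in scored if s[0] > 0), key=lambda s: (-s[0], s[1]))
    return [name for _, name in ranked[:limit]]


print(search_tools(TOOLS, "open issue"))  # ['create_issue', 'list_issues']
```

Exact word matching treats `issue` and `issues` as unrelated, so a real deployment would likely need stemming or semantic ranking.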

## WG Principles

1. **Document discussions** - the WG aims to document trade-offs and discussions rather than dictate one specific implementation. Prefer GitHub Discussions on the WG repository over prolonged Discord threads. Meeting notes from synchronous WG calls are also uploaded to GitHub Discussions for future reference.
2. **Experimental extensions** - the repository houses experimental extensions for different approaches. Extensions SHOULD provide at least Python and TypeScript implementations and include (1) end-to-end working demonstrations and (2) detailed integration instructions for others.
3. **Feedback from deployments** - the WG solicits deployment experiences and feedback from users of extensions to prioritize feature development and changes.

## Leadership

| Role | Name | Organization | GitHub | Term |
| - | - | - | - | - |
| Facilitator | Tapan Chugh | University of Washington | [@chughtapan](https://github.com/chughtapan) | Initial |
| Facilitator | Sam Morrow | GitHub | [@SamMorrowDrums](https://github.com/SamMorrowDrums) | Initial |
| Maintainer | Cliff Hall | Futurescale | [@cliffhall](https://github.com/cliffhall) | Initial |
| Core Maintainer | Kurtis Van Gent | Google | [@kurtisvg](https://github.com/kurtisvg) | Initial |

## Authority & Decision Rights

| Decision Type | Authority Level |
| - | - |
| Meeting logistics & scheduling | WG Leads (autonomous) |
| Proposal prioritization within WG | WG Leads (autonomous) |
| SEP triage & closure (in scope) | WG Leads (autonomous, with documented rationale) |
| Technical design within scope | WG consensus |
| Spec changes (additive) | WG consensus → Core Maintainer approval |
| Spec changes (breaking/fundamental) | WG consensus → Core Maintainer approval + wider review |
| Scope expansion | Core Maintainer approval required |
| WG Member approval | WG Member sponsors |

## Operations

| Meeting | Frequency | Duration | Purpose |
| - | - | - | - |
| Discussion | Weekly | TBD | Requirements alignment, approach review, experimental findings |

Meetings are open to anyone and are listed at [meet.modelcontextprotocol.io](https://meet.modelcontextprotocol.io/tag/progressive-disclosure-wg). Join the [#progressive-disclosure-wg](https://discord.com/channels/1358869848138059966/1425903819186770064) channel on the [MCP Contributors Discord](/community/communication#discord).

## Discussion Topics

The following items form the WG's current work agenda. This list is not exhaustive and will evolve as the group identifies new areas of interest.

| Item | Status | Champion | Notes |
| - | - | - | - |
| Requirements alignment | In Progress | All facilitators | Review approaches, identify common requirements and gaps |
| Experimental findings repo section | Proposed | TBD | Dedicated repo section for implementations and evaluation results |
| MCP Grouping Convention v0.1 | Proposed | TBD | Documented pattern (not spec) for grouping of primitives |

## Lifecycle

**Current Status: Active Exploration**

### Retirement Criteria

* Problem space resolved (conventions established, absorbed into other WGs)
* Insufficient participation to maintain momentum
* Community consensus that grouping is outside the scope of MCP

## Deliverables & Success Metrics

### Success Criteria

* **Short-term**: documented consensus on requirements and evaluation of existing approaches
* **Medium-term**: clear recommendation (convention vs. protocol extension vs. both)
* **Long-term**: interoperable grouping convention across MCP servers and clients

## Resources

* [Working group repo](https://github.com/modelcontextprotocol/progressive-disclosure-wg) - incubation space for the Progressive Disclosure Working Group

## Changelog

| Date | Change |
| - | - |
| 2026-09-21 | Renamed from Primitive Grouping to Progressive Disclosure and converted from Interest Group to Working Group ([meeting notes](https://github.com/modelcontextprotocol/modelcontextprotocol/discussions/3375)) |
| 2026-06-18 | Initial charter |