# Registry Charter
Source: https://modelcontextprotocol.io/community/working-groups/registry

Charter for the MCP Registry Working Group.

## Group Type

**Working Group**

## Mission Statement

The Registry Working Group (WG) builds and maintains the official MCP Registry, an open catalog and API for publicly available MCP servers, so that clients, sub-registries, and end users can discover, evaluate, and install servers with confidence. The WG owns the registry service, the `server.json` schema, the registry API specification, and the sub-registry ecosystem that further distributes server metadata.

## Scope

### In Scope

* **Registry Service**: Operation, reliability, and evolution of the hosted registry at `registry.modelcontextprotocol.io`, including uptime, monitoring, and incident response.
* **Registry API Specification**: The OpenAPI spec defining how any registry (official or private) exposes server metadata.
* **`server.json` Schema**: The standardized format for describing MCP server identity, packages, runtime configuration, and capabilities. Changes are coordinated with the Server Card WG so that Server Card remains a coherent subset of `server.json`.
* **Client SDKs**: Generated or hand-maintained client libraries that make it easy for clients and sub-registries to integrate with the registry API.
* **Publishing & Trust**: Authentication flows (GitHub OAuth, GitHub OIDC, DNS/HTTP verification), namespace ownership, moderation tooling, and community-driven flagging.
* **Adoption & Outreach**: Documentation, onboarding guides, and outreach to drive catalog coverage.
* **Issue Triage & Automation**: Labeling system, triage, and contributor workflow for the registry repo.
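
To illustrate how the Publishing & Trust authentication flows could map to namespace ownership, here is a minimal sketch. It uses server names of the form `namespace/name` with reverse-DNS namespaces: GitHub-based authentication uses `io.github.username/*` or `io.github.orgname/*`, and domain-based authentication (DNS or HTTP) uses `com.example.*/*`. The method labels and the function names are illustrative, not the registry's actual implementation.

```python
def reverse_domain(domain: str) -> str:
    """Turn 'example.com' into 'com.example'."""
    return ".".join(reversed(domain.lower().split(".")))


def owns_namespace(method: str, identity: str, server_name: str) -> bool:
    """Hypothetical check: may this already-verified identity publish server_name?"""
    # Names look like "<namespace>/<name>".
    namespace, sep, short_name = server_name.partition("/")
    if not sep or not short_name:
        return False
    namespace = namespace.lower()

    if method in ("github-oauth", "github-oidc"):
        # identity is a username, or an organization the publisher is an Owner of.
        return namespace == f"io.github.{identity.lower()}"
    if method in ("dns", "http"):
        # Domain-based names have the form com.example.*/*.
        # The trailing dot stops "com.example" from matching "com.exampleevil".
        root = reverse_domain(identity)
        return namespace == root or namespace.startswith(root + ".")
    raise ValueError(f"unknown verification method: {method}")


# Hypothetical identities and server names.
print(owns_namespace("github-oauth", "octo", "io.github.octo/weather"))  # True
print(owns_namespace("dns", "example.com", "com.example.api/search"))    # True
print(owns_namespace("http", "example.com", "com.exampleevil/search"))   # False
```

The sketch keeps authentication (proving who the publisher is) separate from authorization (which names that publisher may use), so a new verification method would only add one branch.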

### Out of Scope

* Runtime aspects of the MCP protocol specification (owned by Core Maintainers and other WGs).
* Server Card format and discovery mechanism (owned by the Server Card WG; this WG coordinates on `server.json` alignment).
* Ranking or choosing between MCP server implementations on behalf of MCP clients or end users.
* Hosting, distributing, or executing MCP server code or binaries. The registry is a metadata catalog, not a package registry.
* Any commitment to deliver an enterprise-ready or reusable registry implementation. The codebase supports only the official hosted instance and is not intended for external deployments.

### Related Groups

* **Server Card WG**: `server.json` and Server Card must stay aligned. The registry will expose Server Cards together with local package-related metadata for published entries, so the two groups must coordinate closely to avoid schema divergence.
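
One way to catch divergence early might be an automated check that every Server Card field also exists in `server.json` with the same type. The sketch below uses two sample schemas with a top-level `properties` map; the field names and the helper function are hypothetical, and it compares only top-level fields.

```python
def card_divergence(server_schema: dict, card_schema: dict) -> list[str]:
    """Hypothetical check: list top-level card fields that break the subset rule."""
    server_props = server_schema.get("properties", {})
    card_props = card_schema.get("properties", {})
    problems = []
    for field in sorted(card_props):
        if field not in server_props:
            problems.append(f"{field}: missing from server.json")
        elif card_props[field].get("type") != server_props[field].get("type"):
            problems.append(f"{field}: type differs")
    return problems


# Hypothetical schemas; these are not the real field definitions.
server_schema = {
    "properties": {
        "name": {"type": "string"},
        "version": {"type": "string"},
        "packages": {"type": "array"},  # extra server.json fields are allowed
    }
}
card_schema = {
    "properties": {
        "name": {"type": "string"},
        "version": {"type": "number"},
        "tagline": {"type": "string"},
    }
}

print(card_divergence(server_schema, card_schema))
# ['tagline: missing from server.json', 'version: type differs']
```

The check is one-directional on purpose: `server.json` may carry fields such as package metadata that a Server Card omits, but not the reverse.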

## Leadership

| Role | Name | Organization | GitHub | Term |
| - | - | - | - | - |
| Lead | Radoslav Dimitrov | Stacklok | [@rdimitrov](https://github.com/rdimitrov) | Initial |

## Authority & Decision Rights

| Decision Type | Authority Level |
| - | - |
| Meeting logistics & scheduling | WG Leads (autonomous) |
| Proposal prioritization within WG | WG Leads (autonomous) |
| SEP triage & closure (in scope) | WG Leads (autonomous, with documented rationale) |
| Technical design within scope | WG consensus |
| Spec changes (additive) | WG consensus → Core Maintainer approval |
| Spec changes (breaking/fundamental) | WG consensus → Core Maintainer approval + wider review |
| Scope expansion | Core Maintainer approval required |
| WG Member approval | WG Member sponsors |

## Membership

| Name | Organization | GitHub | Discord | Level | Maintainer? |
| - | - | - | - | - | - |
| Radoslav Dimitrov | Stacklok | [@rdimitrov](https://github.com/rdimitrov) | dimitrovr | Lead | Yes |
| Tadas Antanavicius | PulseMCP | [@tadasant](https://github.com/tadasant) | tadasant\_ | WG Member | Yes |
| Bob Dickinson | TeamSpark | [@BobDickinson](https://github.com/BobDickinson) | rddthree | WG Member | Yes |
| Preeti Dewani | Ravenmail | [@pree-dew](https://github.com/pree-dew) | pree_dew | WG Member | No |

## Emeritus Membership

| Name | Organization | GitHub | Discord | Level | Maintainer? |
| - | - | - | - | - | - |
| Adam Jones | Anthropic | [@domdomegg](https://github.com/domdomegg) | domdomegg | WG Member | Yes |
| Toby Padilla | GitHub | [@toby](https://github.com/toby) | | WG Member | Yes |

## Operations

| Meeting | Frequency | Duration | Purpose |
| - | - | - | - |
| Working Session | Weekly | 30 min | Technical discussion, triage, and proposal review |

Discord: `#registry-dev`

## Resources

* Registry service repository: [modelcontextprotocol/registry](https://github.com/modelcontextprotocol/registry)

## Deliverables & Success Metrics

### Active Work Items

| Item | Status | Target Date | Champion |
| - | - | - | - |
| Server Card / `server.json` alignment | In Progress | Q2 2026 | [@tadasant](https://github.com/tadasant) |
| Uptime & monitoring automation | Planned | Q2 2026 | TBD |
| Issue triage automation & labeling system | Planned | Q2 2026 | TBD |
| Adoption outreach to popular server maintainers | Ideating | Q3 2026 | TBD |
| Cataloging specification support across clients and sub-registry products | Ideating | Q3 2026 | TBD |
| Client SDK generation / publication | Ideating | Q3 2026 | TBD |
| Registry API v1 GA | Ideating | TBD | TBD |

### Success Criteria

* Registry uptime ≥ 99.9% with automated monitoring and alerting.
* `server.json` schema and Server Card format aligned with no unintentional divergence.
* A majority of popular, publicly available MCP servers published to the registry.
* At least one client SDK (generated or hand-maintained) available for registry consumers.
* Registry API v1 specification finalized and stable.
* Active sub-registry ecosystem consuming the official registry API.
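
To make the 99.9% uptime criterion concrete, the sketch below converts it into an allowed downtime budget. The charter does not specify a measurement window, so the 30-day and 365-day windows are assumptions, and the helper names are hypothetical.

```python
from fractions import Fraction

TARGET = Fraction("0.999")  # uptime target; Fraction avoids float rounding error


def downtime_budget_minutes(window_days: int) -> float:
    """Hypothetical helper: minutes of downtime allowed in the window."""
    total_minutes = window_days * 24 * 60
    return float(total_minutes * (1 - TARGET))


def meets_target(successful_checks: int, total_checks: int) -> bool:
    """Hypothetical helper: assumes uptime is the share of passing health checks."""
    return Fraction(successful_checks, total_checks) >= TARGET


# Assumed measurement windows.
print(downtime_budget_minutes(30))   # 43.2
print(downtime_budget_minutes(365))  # 525.6 (8.76 hours)
print(meets_target(9990, 10000))     # True
```

Under a 30-day window, a single outage longer than about 43 minutes would miss the target.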

## Changelog

| Date | Change |
| - | - |
| 2026-07-30 | @tadasant stepped down as Lead; @rdimitrov is now sole Lead (@tadasant remains a WG Member) |
| 2026-04-08 | Initial charter |