# SDK Working Group Charter
Source: https://modelcontextprotocol.io/community/working-groups/sdk

Charter for the MCP SDK Working Group.

## Group Type

**Working Group**

## Mission Statement

The SDK Working Group (SDK WG) keeps the official MCP SDKs consistent, conformant, and current with the specification. It coordinates implementation of new protocol versions across languages, governs the [SDK Tiering System](/community/sdk-tiers), and establishes shared design patterns where they fit, so that developers get a coherent experience across SDKs while each SDK remains idiomatic to its language.

## Scope

### In Scope

* **SDK Tiering**: Operating the [SDK Tiering System](/community/sdk-tiers), including reviewing tier advancement requests, applying relegation criteria, and maintaining the published tier assignments.
* **Official SDK Roster**: Evaluating proposals to add new official SDKs or retire existing ones.
* **Release Coordination**: Aligning Tier-1 SDK release plans with specification version dates so that protocol features land in SDKs on the timelines their tier requires.
* **Cross-SDK Design Guidance**: Recommending common patterns for SDK API surface, versioning, deprecation, error handling, and extension packaging, so that SDKs remain recognizably similar across languages while staying idiomatic.
* **Conformance Integration**: Working with the Conformance Testing project to ensure each official SDK runs the conformance suite and publishes results.
* **Maintainer Coordination**: Providing a forum for per-language SDK maintainers to share implementation experience and raise specification ambiguities with Core Maintainers.

### Out of Scope

* **Per-SDK day-to-day maintenance**: Issue triage, PR review, and releases for an individual SDK remain the responsibility of that SDK's maintainers as listed in [MAINTAINERS.md](https://github.com/modelcontextprotocol/modelcontextprotocol/blob/main/MAINTAINERS.md).
* **Specification authorship**: Protocol changes are proposed through the [Specification Enhancement Proposal (SEP) process](/community/sep-guidelines) and owned by the relevant working group or Core Maintainers. The SDK WG implements accepted SEPs; it does not own spec sections.
* **Conformance test authoring**: The conformance test suite itself is owned by the [Conformance Testing](https://github.com/modelcontextprotocol/conformance) project.
* **Third-party and community SDKs**: SDKs outside the [modelcontextprotocol](https://github.com/modelcontextprotocol) organization are not governed by this group.

### Related Groups

* **[Transports WG](/community/working-groups/transports)**: Transport implementations are a substantial part of every SDK. The SDK WG coordinates with the Transports WG on rollout sequencing when transport SEPs land.
* **Conformance Testing**: Tier assignments depend on conformance scores. The SDK WG consumes conformance results and reports gaps in test coverage back to the project.
* **All specification-producing WGs**: The SDK WG is a downstream consumer of accepted SEPs and coordinates reference-implementation timing with the originating group.

## Leadership

| Role | Name | Organization | GitHub | Term |
| - | - | - | - | - |
| Lead | Felix Weinberger | Anthropic | [@felixweinberger](https://github.com/felixweinberger) | Ongoing |

## Authority & Decision Rights

| Decision Type | Authority Level |
| - | - |
| Meeting logistics & scheduling | WG Leads (autonomous) |
| Proposal prioritization within WG | WG Leads (autonomous) |
| SDK tier advancement or relegation | WG consensus |
| Cross-SDK design guidance | WG consensus (advisory to per-SDK maintainers) |
| Per-SDK releases, versioning, API design | That SDK's maintainers (autonomous) |
| Adding or retiring an official SDK | WG consensus → Core Maintainer approval |
| Changes to the tiering criteria | WG consensus → Core Maintainer approval |
| Scope expansion | Core Maintainer approval required |
| WG Member approval | WG Member sponsors |
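
The table can be read as an ordered approval chain per decision type. The following is a minimal sketch, assuming that `→` means sequential approval and that a decision is settled once every party in its chain has approved. The decision keys, `Approver`, `APPROVAL_CHAINS`, and `next_approver` are hypothetical names for illustration, not working group tooling.

```python
from __future__ import annotations

from enum import Enum


class Approver(Enum):
    """Parties from the Authority Level column (hypothetical identifiers)."""

    WG_LEADS = "WG Leads"
    WG_CONSENSUS = "WG consensus"
    SDK_MAINTAINERS = "That SDK's maintainers"
    CORE_MAINTAINERS = "Core Maintainers"
    MEMBER_SPONSORS = "WG Member sponsors"


# Assumption: the keys are made-up shorthand for the table rows, and a
# multi-element tuple is an ordered chain (the arrow in the table).
APPROVAL_CHAINS: dict[str, tuple[Approver, ...]] = {
    "meeting_logistics": (Approver.WG_LEADS,),
    "proposal_prioritization": (Approver.WG_LEADS,),
    "tier_change": (Approver.WG_CONSENSUS,),
    "design_guidance": (Approver.WG_CONSENSUS,),  # advisory only
    "per_sdk_release": (Approver.SDK_MAINTAINERS,),
    "roster_change": (Approver.WG_CONSENSUS, Approver.CORE_MAINTAINERS),
    "tiering_criteria": (Approver.WG_CONSENSUS, Approver.CORE_MAINTAINERS),
    "scope_expansion": (Approver.CORE_MAINTAINERS,),
    "member_approval": (Approver.MEMBER_SPONSORS,),
}


def next_approver(decision: str, granted: set[Approver]) -> Approver | None:
    """Return the earliest step not yet granted, or None if all are granted."""
    for step in APPROVAL_CHAINS[decision]:
        if step not in granted:
            return step
    return None


# Adding an SDK after WG consensus still needs Core Maintainer approval.
pending = next_approver("roster_change", {Approver.WG_CONSENSUS})
print(pending.value if pending else "approved")  # prints "Core Maintainers"
```

This reading highlights one distinction in the table: moving an SDK between tiers needs only WG consensus, while changing the tiering criteria themselves also needs Core Maintainer approval.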

## Membership

WG Members are the maintainers of each official SDK, as recorded in [MAINTAINERS.md](https://github.com/modelcontextprotocol/modelcontextprotocol/blob/main/MAINTAINERS.md) and in the corresponding roles in [modelcontextprotocol/access](https://github.com/modelcontextprotocol/access). Maintainers of any official SDK are WG Members by default.

## Operations

| Meeting | Frequency | Duration | Purpose |
| - | - | - | - |
| Working Session | Biweekly | 45 min | Release coordination, tier reviews, cross-SDK design |

The group communicates in the `#general-sdk-dev` Discord channel and in the SDK Working Group category of [GitHub Discussions](https://github.com/modelcontextprotocol/modelcontextprotocol/discussions).

## Deliverables & Success Metrics

### Active Work Items

| Item | Status | Target Date | Champion |
| - | - | - | - |
| 2026-06-30 spec support across Tier-1 SDKs | Planning | 2026 Q3 | Per-SDK maintainers |
| Cross-SDK guidance for stateless transport adoption | In progress | 2026 Q2 | WG Leads |
| Quarterly tier review | Recurring | Quarterly | WG Leads |

### Success Criteria

* All official SDKs have a published tier and a passing conformance run on their default branch.
* Tier-1 SDKs ship support for each released specification version within the timeline their tier requires.
* Tier advancement and relegation decisions are recorded with rationale in GitHub Discussions.
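
The first criterion is mechanical enough to express as a check. The following is a minimal sketch, assuming each SDK's published tier and default-branch conformance result are already collected into one record. `SdkStatus`, its fields, `unmet_criteria`, and the sample SDK names and values are hypothetical and do not describe real SDKs or an existing tool.

```python
from __future__ import annotations

from dataclasses import dataclass


@dataclass(frozen=True)
class SdkStatus:
    """Hypothetical per-SDK record; the field layout is an assumption."""

    name: str
    published_tier: int | None  # None means no tier has been published
    default_branch_conformance_passed: bool


def unmet_criteria(sdks: list[SdkStatus]) -> dict[str, list[str]]:
    """Map each SDK that misses the criterion to the reasons it misses it."""
    report: dict[str, list[str]] = {}
    for sdk in sdks:
        reasons = []
        if sdk.published_tier is None:
            reasons.append("no published tier")
        if not sdk.default_branch_conformance_passed:
            reasons.append("no passing conformance run on default branch")
        if reasons:  # SDKs that meet both conditions are left out
            report[sdk.name] = reasons
    return report


# Placeholder inputs, not real SDK data.
roster = [
    SdkStatus("example-sdk-a", 1, True),
    SdkStatus("example-sdk-b", None, True),
]
print(unmet_criteria(roster))  # prints {'example-sdk-b': ['no published tier']}
```

Under these assumptions, the criterion holds when the report is empty. Returning reasons instead of a single boolean shows which of the two conditions each SDK still misses.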

## Changelog

| Date | Change |
| - | - |
| 2026-04-28 | Initial charter |