# Server Card Charter
Source: https://modelcontextprotocol.io/community/working-groups/server-card

Charter for the MCP Server Card Working Group.

## Group Type

**Working Group**

## Mission Statement

The Server Card Working Group exists to define common mechanisms for discovering and using MCP servers, and to provide guidance on how those mechanisms fit into broader AI standardization efforts around discovery. Concretely, the WG will define what constitutes an MCP Server Card, the standardized document format a Server Card must follow, and how clients discover the Server Card for a given server.

## Scope

### In Scope

* **Specification Work**: SEPs or extensions defining what constitutes an MCP Server Card and the specific format of the Server Card document.
* **Discovery Mechanism**: Specification of how an MCP Server Card document is discovered (well-known URL, resource-based discovery, etc.).
* **Cross-Ecosystem Coordination**: A recommendation to the [AI Card](https://github.com/Agent-Card/ai-card) effort on how to interact with MCP Server Cards.
* **Documentation**: Specification sections and guidance covering Server Card authoring and consumption.
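
To illustrate the well-known URL option listed under Discovery Mechanism, the following is a minimal sketch of how a client might locate a card, assuming the card is a JSON object served from the origin's `/.well-known/` path (the convention defined in RFC 8615). This charter does not fix the path suffix or the retrieval rules, so the suffix `example-server-card.json`, the host `mcp.example.com`, and all function names are hypothetical.

```python
import json
from typing import Any, Callable
from urllib.parse import urlsplit, urlunsplit
from urllib.request import Request, urlopen

# ASSUMPTION: placeholder suffix; the real one is for the WG to specify.
HYPOTHETICAL_SUFFIX = "example-server-card.json"


def well_known_url(server_url: str, suffix: str = HYPOTHETICAL_SUFFIX) -> str:
    """Hypothetical helper: map a server URL to a well-known card URL."""
    parts = urlsplit(server_url)
    if parts.scheme not in ("http", "https") or not parts.netloc:
        raise ValueError(f"not an HTTP(S) URL: {server_url!r}")
    # Keep the scheme and authority; replace the path, drop query and fragment.
    return urlunsplit((parts.scheme, parts.netloc, f"/.well-known/{suffix}", "", ""))


def http_get(url: str) -> bytes:
    """Hypothetical helper: fetch a URL and return the raw response body."""
    request = Request(url, headers={"Accept": "application/json"})
    with urlopen(request, timeout=10) as response:
        return response.read()


def discover_card(
    server_url: str, fetch: Callable[[str], bytes] = http_get
) -> dict[str, Any]:
    """Hypothetical helper: fetch and parse the card for a server URL."""
    # ASSUMPTION: the card is a single top-level JSON object.
    card = json.loads(fetch(well_known_url(server_url)))
    if not isinstance(card, dict):
        raise ValueError("expected the card to be a JSON object")
    return card


if __name__ == "__main__":
    # Hypothetical host; only the URL is computed here, nothing is fetched.
    print(well_known_url("https://mcp.example.com/v1/mcp"))
    # https://mcp.example.com/.well-known/example-server-card.json
```

In this sketch the lookup is a plain HTTP request made outside any MCP session, so it requires no change to the initialization handshake or transport layer.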

### Out of Scope

* Changes to the MCP initialization handshake or transport layer.
* A general-purpose MCP server registry or catalog (owned by the Registry WG).
* Internationalization of Server Card content until an MCP-wide i18n approach is defined.

### Related Groups

* **Registry WG**: The Server Card format should stay as close as possible to a subset of `server.json`; coordination is required to keep the two formats from diverging.
* **AI Card effort** (external): Ongoing discussion on whether and how an AI Catalog can link directly to an MCP Server Card.
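
One way to read the "subset of `server.json`" goal is that every field in a Server Card should also exist, at the same nesting path, in `server.json`. The following is a rough sketch of such a check under that assumption; the function names and sample field names are hypothetical and do not come from either format's specification.

```python
from typing import Any


def field_paths(doc: dict[str, Any], prefix: str = "") -> set[str]:
    """Hypothetical helper: collect dotted paths for all nested object keys."""
    paths: set[str] = set()
    for key, value in doc.items():
        path = f"{prefix}{key}"
        paths.add(path)
        # Recurse into nested objects only; lists are treated as leaf values.
        if isinstance(value, dict):
            paths |= field_paths(value, f"{path}.")
    return paths


def divergent_fields(card: dict[str, Any], server_json: dict[str, Any]) -> list[str]:
    """Hypothetical helper: list card paths that are absent from server.json."""
    return sorted(field_paths(card) - field_paths(server_json))


if __name__ == "__main__":
    # ASSUMPTION: all field names below are illustrative placeholders.
    server_json = {"name": "demo", "description": "Demo", "links": {"home": "h"}}
    card = {"name": "demo", "links": {"home": "h"}, "cardOnlyField": True}
    print(divergent_fields(card, server_json))  # ['cardOnlyField']
```

An empty result means the card's field paths form a subset for that pair of documents. The sketch compares instances only, so a real alignment check would more likely compare the two schemas, including field types.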

## Leadership

| Role | Name | Organization | GitHub | Term |
| - | - | - | - | - |
| Lead | David Soria Parra | Anthropic | [@dsp-ant](https://github.com/dsp-ant) | 6 months (ends Aug 14, 2026) |
| Lead | Sam Morrow Drums | GitHub | [@SamMorrowDrums](https://github.com/SamMorrowDrums) | 6 months (ends Aug 14, 2026) |

## Authority & Decision Rights

| Decision Type | Authority Level |
| - | - |
| Meeting logistics & scheduling | WG Leads (autonomous) |
| Proposal prioritization within WG | WG Leads (autonomous) |
| SEP triage & closure (in scope) | WG Leads (autonomous, with documented rationale) |
| Technical design within scope | WG consensus |
| Spec changes (additive) | WG consensus → Core Maintainer approval |
| Spec changes (breaking/fundamental) | WG consensus → Core Maintainer approval + wider review |
| Scope expansion | Core Maintainer approval required |
| WG Member approval | WG Member sponsors |

## Membership

| Name | Organization | GitHub | Discord | Level |
| - | - | - | - | - |
| David Soria Parra | Anthropic | [@dsp-ant](https://github.com/dsp-ant) | | Lead |
| Sam Morrow Drums | GitHub | [@SamMorrowDrums](https://github.com/SamMorrowDrums) | | Lead |
| Tadas Antanavicius | | [@tadasant](https://github.com/tadasant) | | WG Member |

## Operations

| Meeting | Frequency | Duration | Purpose |
| - | - | - | - |
| Working Session | Weekly | 60 min | Technical discussion, proposal review |

Discord: [#server-card-wg](https://discord.com/channels/1358869848138059966/1399986204405141534)

## Resources

* Experimental extension repository: [modelcontextprotocol/experimental-ext-server-card](https://github.com/modelcontextprotocol/experimental-ext-server-card)

## Deliverables & Success Metrics

### Active Work Items

| Item | Status | Target Date | Champion |
| - | - | - | - |
| [SEP-2127: MCP Server Cards](https://github.com/modelcontextprotocol/modelcontextprotocol/pull/2127) | Draft | End of March | @dsp-ant |
| Reference implementation in Tier-1 SDKs | - | End of April | TBD |

### Success Criteria

* Spec changes accepted by Core Maintainers.
* SDK implementations available.
* Proposal implemented by real-world clients with significant reach.
* Proposal implemented by real-world servers with significant reach.

## Changelog

| Date | Change |
| - | - |
| 2026-03-26 | Initial charter |