# Skills Over MCP Charter
Source: https://modelcontextprotocol.io/community/working-groups/skills-over-mcp

Charter for the MCP Skills Over MCP Working Group.

## Group Type

**Working Group**

## Mission Statement

The Skills Over MCP Working Group defines how "agent skills" (rich, structured
instructions for agent workflows) are discovered, distributed, and consumed through MCP.
Native skills support in host applications demonstrates strong demand. The group
emerged from discussion on [SEP-2076: Agent Skills as a First-Class MCP Primitive](https://github.com/modelcontextprotocol/modelcontextprotocol/pull/2076),
which raised open questions about whether existing MCP primitives suffice and which
conventions to standardize. Because solutions touch the protocol spec, registry schema,
SDK implementations, and client behavior, the WG produces specification extensions,
reference implementations, and coordination artifacts.

[SEP-2640 — Skills Extension](/seps/2640-skills-extension) is Final. The WG maintains
the official [Skills extension](/extensions/skills/overview)
(`io.modelcontextprotocol/skills`) in
[modelcontextprotocol/ext-skills](https://github.com/modelcontextprotocol/ext-skills).
Current work focuses on implementation support, interoperability, and evolution
of the published extension.

## Scope

### In Scope

* **Specification Work**: Maintain and evolve the Skills extension, with changes
  tracked in the [decision log](https://github.com/modelcontextprotocol/ext-skills/blob/main/docs/decisions.md);
  propose related core protocol changes through the SEP process
* **Reference Implementations**: SDK components and reference servers demonstrating
  skill discovery and consumption patterns
* **Cross-Cutting Concerns**: Coordination with the Registry WG (skills discovery/distribution,
  registry schema changes), the Agents IG (skill activation, server metadata consumption),
  the [Progressive Disclosure WG](/community/working-groups/progressive-disclosure)
  (progressive disclosure patterns), and external projects including
  the [Agent Skills](https://agentskills.io/) spec (content format and well-known URI
  discovery), FastMCP, and PydanticAI
* **Documentation**: Specification sections and guidance covering skill authoring,
  discovery, and consumption

### Out of Scope

* **Registry schema decisions**: Schema ownership belongs to the Registry WG; this WG
  contributes requirements but does not own the schema
* **Client implementation mandates**: This WG can document patterns but cannot require
  specific client behavior
* **Plugin/bundle packaging**: Installable bundles (skills + servers + subagents +
  configuration as a single artifact) have surfaced in use cases but belong to a broader
  packaging effort

### Related Groups

* **Agents IG**: Skill activation and how agents consume server metadata
* **Registry WG**: Skills discovery/distribution and registry schema changes
* **[Progressive Disclosure WG](/community/working-groups/progressive-disclosure)**: Progressive disclosure patterns

## Leadership

| Role | Name | Organization | GitHub | Term |
| - | - | - | - | - |
| Lead | Ola Hungerford | Nordstrom / MCP Maintainer | [@olaservo](https://github.com/olaservo) | Initial |
| Lead | Peter Alexander | Core Maintainer | [@poita](https://github.com/poita) | Initial |
| Lead | Sambhav Kothari | Bloomberg / MCP Maintainer | [@sambhav](https://github.com/sambhav) | Initial |

## Authority & Decision Rights

| Decision Type | Authority Level |
| - | - |
| Meeting logistics & scheduling | WG Leads (autonomous) |
| Proposal prioritization within WG | WG Leads (autonomous) |
| SEP triage & closure (in scope) | WG Leads (autonomous, with documented rationale) |
| Technical design within scope | WG consensus |
| Spec changes (additive) | WG consensus → Core Maintainer approval |
| Spec changes (breaking/fundamental) | WG consensus → Core Maintainer approval + wider review |
| Scope expansion | Core Maintainer approval required |
| WG Member approval | WG Member sponsors |

## Membership

| Name | Organization | GitHub | Discord | Level |
| - | - | - | - | - |
| Ola Hungerford | Nordstrom / MCP Maintainer | [@olaservo](https://github.com/olaservo) | | Lead |
| Peter Alexander | Core Maintainer | [@poita](https://github.com/poita) | | Lead |
| Sambhav Kothari | Bloomberg / MCP Maintainer | [@sambhav](https://github.com/sambhav) | | Lead |
| Yu Yi | Google | [@erain](https://github.com/erain) | | Participant |
| Sunish Sheth | Databricks | [@sunishsheth2009](https://github.com/sunishsheth2009) | | Participant |
| Keith A Groves | Hyix | [@keithagroves](https://github.com/keithagroves) | | Participant |
| Peder Holdgaard Pedersen | Saxo Bank / MCP Maintainer | [@pederhp](https://github.com/pederhp) | | Participant |
| Sam Morrow | GitHub | [@SamMorrowDrums](https://github.com/SamMorrowDrums) | | Participant |
| Jacob MacDonald | Google | [@jakemac53](https://github.com/jakemac53) | | Participant |
| Jonathan Hefner | Independent / MCP Maintainer | [@jonathanhefner](https://github.com/jonathanhefner) | | Participant |
| Luca Chang | AWS / MCP Maintainer | [@LucaButBoring](https://github.com/LucaButBoring) | | Participant |
| Bob Dickinson | TeamSpark.ai / MCP Maintainer | [@BobDickinson](https://github.com/BobDickinson) | | Participant |
| Radoslav Dimitrov | Stacklok / MCP Maintainer | [@rdimitrov](https://github.com/rdimitrov) | | Participant |
| Juan Antonio Osorio | Stacklok | [@JAORMX](https://github.com/JAORMX) | | Participant |
| Kaxil Naik | Astronomer / Apache Airflow PMC | [@kaxil](https://github.com/kaxil) | | Participant |
| Cliff Hall | Futurescale | [@cliffhall](https://github.com/cliffhall) | | Participant |
| Haoyu Wang | Google | [@helloeve](https://github.com/helloeve) | | Participant |
| Nate Barbettini | Arcade.dev | [@nbarbettini](https://github.com/nbarbettini) | | Participant |

## Operations

| Meeting | Frequency | Duration | Purpose |
| - | - | - | - |
| Working Session | Weekly (Tuesdays) | 60 minutes | Technical discussion, pattern evaluation, proposal review; open to all participants |

The default start time is 9:00 AM Pacific. Sessions may occasionally be scheduled earlier to better accommodate non-US time zones.

Meetings are published at [meet.modelcontextprotocol.io](https://meet.modelcontextprotocol.io). Agendas are posted in advance per MCP meeting policy. Meeting notes are published to [Meeting Notes — Skills Over MCP WG](https://github.com/modelcontextprotocol/modelcontextprotocol/discussions/categories/meeting-notes-skills-over-mcp-wg).

Discord: [#skills-over-mcp-wg](https://discord.com/channels/1358869848138059966/1464745826629976084)

## Resources

* [Skills extension overview](/extensions/skills/overview) and [Final SEP-2640](/seps/2640-skills-extension)
* Specification and WG documents: [modelcontextprotocol/ext-skills](https://github.com/modelcontextprotocol/ext-skills)
* [Implementations](https://github.com/modelcontextprotocol/ext-skills/blob/main/docs/implementations.md) and [client support](/extensions/client-matrix)
* [Decision log](https://github.com/modelcontextprotocol/ext-skills/blob/main/docs/decisions.md) and [archived design work](https://github.com/modelcontextprotocol/ext-skills/tree/main/docs/archive)

## Deliverables & Success Metrics

### Completed Milestones

* [SEP-2640](/seps/2640-skills-extension) is **Final**, merged on September 13, 2026.
* The official specification is published in [ext-skills](https://github.com/modelcontextprotocol/ext-skills/blob/main/specification/beta/skills.mdx), with a [website overview](/extensions/skills/overview).
* [Skills conformance scenarios](https://github.com/modelcontextprotocol/conformance/pull/330) were merged on September 11, 2026.

### Current Work

Proposals, implementation work, and coordination are tracked in
[ext-skills issues](https://github.com/modelcontextprotocol/ext-skills/issues),
which link to the SDK or client issues where the implementation lives.
Owners, progress, and priorities are maintained there rather than in this charter.

### Success Criteria

* **Specification**: A published Resources-based Skills extension (achieved when SEP-2640 reached Final status).
* **Implementation**: SDK and host implementations that pass the applicable conformance scenarios.
* **Interoperability**: Independent MCP servers and clients that discover and load skills consistently.

## Changelog

| Date | Change |
| - | - |
| 2026-09-15 | Added @nbarbettini (Arcade.dev) as Participant |
| 2026-04-25 | Linked SEP-2640 in Active Work Items; added @helloeve (Google) as Participant |
| 2026-04-16 | Converted from Interest Group to Working Group |
| 2026-04-14 | Initial charter (formalized from [experimental-ext-skills](https://github.com/modelcontextprotocol/experimental-ext-skills) repo README, which served as the de facto charter before the charter process was established via [SEP-2149](https://github.com/modelcontextprotocol/modelcontextprotocol/pull/2149)) |
| 2026-02-01 | IG formed; experimental repo created |