# Tasks and Events Charter
Source: https://modelcontextprotocol.io/community/working-groups/tasks-events

Charter for the MCP Tasks and Events Working Group.

## Group Type

**Working Group**

## Mission Statement

The Tasks and Events Working Group (WG) continues the development of Tasks, MCP's existing foundation for durable asynchronous execution, and defines how servers proactively notify clients of state changes. Today, clients learn about server-side updates by polling or by holding a Server-Sent Events (SSE) connection open. This WG will specify a standardized callback mechanism (webhooks or similar) that lets servers push notifications when new data is available, with defined ordering guarantees that hold across all transports.
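
To illustrate how a client can order events without relying on the transport, here is a minimal sketch of a client-side callback handler. SEP-3415 (Events Extension) does not provide protocol-level ordering guarantees or sequence numbers: webhook delivery order is best-effort, clients that need ordering use the `timestamp` field, and `eventId` is for client-side deduplication within a subscription. The `Event` class and `OrderedReceiver` are helper names chosen for illustration; they are not taken from the Tasks or Events specifications.

```python
from dataclasses import dataclass
from typing import Callable


@dataclass(frozen=True)
class Event:
    """Local helper shape, not defined by this charter or any SEP."""

    event_id: str  # The event's `eventId`.
    timestamp: int  # The event's `timestamp`, simplified to a sortable number.
    payload: str


class OrderedReceiver:
    """Handler that passes buffered events on in timestamp order, once each."""

    def __init__(self, handle: Callable[[Event], None]) -> None:
        self._handle = handle
        self._seen: set[str] = set()
        self._pending: list[Event] = []

    def on_callback(self, event: Event) -> None:
        if event.event_id in self._seen:
            return  # Already seen: drop the duplicate.
        self._seen.add(event.event_id)
        self._pending.append(event)  # Buffer until the next flush.

    def flush(self) -> None:
        # Release the buffered events in timestamp order.
        for event in sorted(self._pending, key=lambda e: e.timestamp):
            self._handle(event)
        self._pending.clear()


delivered: list[str] = []
receiver = OrderedReceiver(lambda e: delivered.append(e.payload))

# Event e2 arrives early and is later redelivered.
for event in [
    Event("e2", 2, "b"),
    Event("e1", 1, "a"),
    Event("e2", 2, "b"),
    Event("e3", 3, "c"),
]:
    receiver.on_callback(event)
receiver.flush()

print(delivered)  # ['a', 'b', 'c']
```

Because the timestamp travels in the event itself, this approach does not rely on the transport to preserve order. The sketch orders only the events buffered before each flush, so a real design would also need a way to handle an earlier event that arrives late.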

## Scope

### In Scope

* **Tasks**: Stabilization of the
  [`io.modelcontextprotocol/tasks`](https://github.com/modelcontextprotocol/modelcontextprotocol/pull/2663)
  extension and its promotion into the core MCP protocol, including collecting
  implementation feedback, resolving ambiguities, and evaluating proposed changes
  to its lifecycle.
* **Specification Work**: SEPs defining the trigger/callback mechanism, subscription lifecycle, delivery semantics, and event ordering guarantees.
* **Reference Implementations**: SDK components demonstrating server-initiated notifications and client-side callback handling.
* **Cross-Cutting Concerns**: Coordination with the Transports WG on transport-specific delivery behavior, and with the Agents IG on agent-backed use cases that depend on Tasks or event triggers.
* **Documentation**: The Tasks specification, and specification sections covering event-driven patterns and migration guidance from polling-based approaches.
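
The subscription lifecycle and delivery semantics listed under **Specification Work** can be pictured with a minimal server-side sketch. It assumes a simple subscribe/unsubscribe lifecycle and bounded retry on failed delivery, with an in-process function standing in for a webhook call. `SubscriptionRegistry`, its methods, and `max_attempts` are hypothetical; they do not describe any SDK API or the behavior a SEP specifies.

```python
from typing import Callable

# Assumption: a plain function stands in for the callback (e.g. a webhook call),
# and it signals a failed delivery by raising ConnectionError.
Callback = Callable[[str], None]


class SubscriptionRegistry:
    """Hypothetical registry with bounded-retry delivery."""

    def __init__(self, max_attempts: int = 3) -> None:
        self._max_attempts = max_attempts
        self._subs: dict[str, Callback] = {}

    def subscribe(self, sub_id: str, callback: Callback) -> None:
        self._subs[sub_id] = callback

    def unsubscribe(self, sub_id: str) -> None:
        self._subs.pop(sub_id, None)  # Unknown IDs are ignored.

    def publish(self, payload: str) -> list[str]:
        """Deliver to every subscriber and return the IDs that never succeeded."""
        failed = []
        for sub_id, callback in list(self._subs.items()):
            for _ in range(self._max_attempts):
                try:
                    callback(payload)
                    break  # Delivered: stop retrying this subscriber.
                except ConnectionError:
                    continue
            else:
                failed.append(sub_id)  # Every attempt failed.
        return failed


attempts: list[str] = []


def flaky(payload: str) -> None:
    """Fail the first delivery and accept later ones."""
    attempts.append(payload)
    if len(attempts) == 1:
        raise ConnectionError("simulated outage")


registry = SubscriptionRegistry()
registry.subscribe("sub-1", flaky)
failed = registry.publish("task completed")
registry.unsubscribe("sub-1")
registry.publish("not delivered")  # No subscribers remain.

print(failed, len(attempts))  # [] 2
```

Even this small sketch raises questions a specification has to settle: a retry can deliver the same event twice, and a bounded retry can give up without delivering it at all.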

### Out of Scope

* Changes to the transport wire format or session model (owned by the Transports WG).
* General-purpose pub/sub infrastructure beyond what the MCP protocol requires.
* Modifications to existing notification primitives (`notifications/resources/updated`, `notifications/tools/list_changed`, etc.) that do not relate to proactive server-initiated delivery.
* Evaluation of agent-backed MCP use cases and of a possible Agents Extension, which belongs to the Agents IG.

### Related Groups

* **[Transports WG](/community/working-groups/transports)**: Delivery and ordering guarantees depend on transport capabilities, so callback semantics must be consistent across stdio, Streamable HTTP, and future transports.
* **[Agents IG](/community/interest-groups/agents)**: Agent-as-tool, remote-agent, and supervisor/sub-agent patterns depend on Tasks and on task completion notifications. The IG provides use cases and requirements; this WG owns the protocol surface.

## Leadership

| Role | Name | Organization | GitHub | Term |
| - | - | - | - | - |
| Lead | Clare Liguori | Amazon Web Services | [@clareliguori](https://github.com/clareliguori) | Initial |
| Lead | Peter Alexander | - | [@poita](https://github.com/poita) | Initial |
| Lead | Luca Chang | Amazon Web Services | [@LucaButBoring](https://github.com/LucaButBoring) | Initial |
| Lead | Caitie McCaffrey | Microsoft | [@CaitieM20](https://github.com/CaitieM20) | Initial |

## Authority & Decision Rights

| Decision Type | Authority Level |
| - | - |
| Meeting logistics & scheduling | WG Leads (autonomous) |
| Proposal prioritization within WG | WG Leads (autonomous) |
| SEP triage & closure (in scope) | WG Leads (autonomous, with documented rationale) |
| Technical design within scope | WG consensus |
| Spec changes (additive) | WG consensus → Core Maintainer approval |
| Spec changes (breaking/fundamental) | WG consensus → Core Maintainer approval + wider review |
| Scope expansion | Core Maintainer approval required |
| WG Member approval | WG Member sponsors |

## Membership

| Name | Organization | GitHub | Discord | Level |
| - | - | - | - | - |
| Clare Liguori | Amazon Web Services | [@clareliguori](https://github.com/clareliguori) | | Lead |
| Peter Alexander | - | [@poita](https://github.com/poita) | | Lead |
| Luca Chang | Amazon Web Services | [@LucaButBoring](https://github.com/LucaButBoring) | | Lead |
| Caitie McCaffrey | Microsoft | [@CaitieM20](https://github.com/CaitieM20) | | Lead |

## Operations

| Meeting | Frequency | Duration | Purpose |
| - | - | - | - |
| Working Session | Weekly | 30 min | Technical discussion, proposal review |

The meeting schedule is published at
[meet.modelcontextprotocol.io](https://meet.modelcontextprotocol.io).

## Resources

* Incubation repository: [modelcontextprotocol/experimental-ext-triggers-events](https://github.com/modelcontextprotocol/experimental-ext-triggers-events)
* Tasks extension repository:
  [modelcontextprotocol/ext-tasks](https://github.com/modelcontextprotocol/ext-tasks)
* Tasks specification:
  [SEP-2663: Tasks Extension](/seps/2663-tasks-extension)
* Events extension repository:
  [modelcontextprotocol/ext-events](https://github.com/modelcontextprotocol/ext-events)
* Events specification:
  [SEP-3415: Events Extension](/seps/3415-events-extension)

## Deliverables & Success Metrics

### Active Work Items

| Item | Status | Target Date | Champion |
| - | - | - | - |
| Tasks stabilization and core protocol promotion | In Progress | | [@LucaButBoring](https://github.com/LucaButBoring) |
| [SEP-3415: Events Extension](/seps/3415-events-extension) | Final | | [@poita](https://github.com/poita) |
| Reference implementation in Tier-1 SDKs | - | End of April | TBD |

### Success Criteria

* Tasks is fully stabilized based on implementation feedback and promoted from an
  extension into the core MCP protocol.
* Lifecycle ambiguities and conformance gaps that block Tasks stabilization are
  resolved or given an explicit disposition.
* An accepted SEP defines the trigger/callback mechanism and its subscription lifecycle.
* Reference implementations exist in at least two Tier-1 SDKs.
* Conformance tests cover the new primitives.

## Changelog

| Date | Change |
| - | - |
| 2026-03-24 | Initial charter (as the Triggers and Events WG) |
| 2026-10-16 | Renamed to Tasks and Events WG. Tasks scope and its leads moved here from the Agents WG. |