# Transports Charter
Source: https://modelcontextprotocol.io/community/working-groups/transports

Charter for the MCP Transports Working Group.

## Group Type

**Working Group**

## Mission Statement

The Transports Working Group evolves MCP transport bindings and transport-adjacent
protocol architecture so implementations remain interoperable, scalable, reliable,
and easy to operate across local and remote deployments. The WG produces transport
proposals, SEPs, implementation evidence, and guidance. The
[working group repository](https://github.com/modelcontextprotocol/transports-wg)
tracks the WG's current technical focus, proposal strategy, and supporting detail
within the scope this charter defines.

## Scope

### In Scope

* **Transport Bindings**: Framing, delivery, request and envelope metadata,
  cancellation and termination, connection lifecycle, backward compatibility, and
  the behavior of existing and future MCP transports. The current specification's
  [transport overview](/specification/draft/basic/transports) defines the boundary
  between a transport binding and core protocol semantics.
* **Scalability and Reliability**: Transport-level connection management, resource
  efficiency, multiplexing, load distribution, error handling, reconnection,
  resumption, and the delivery and ordering guarantees offered by a binding.
* **Transport-Adjacent Protocol Architecture**: Protocol-wide message-flow concerns
  required for scalable, interoperable bindings, including request association,
  per-request metadata, stateless operation, and migration from legacy initialization
  and transport-session models.
* **Transport Security**: Binding and envelope security requirements such as Origin
  validation, TLS, mTLS, and certificate handling, coordinated with the Security IG.
  Credential carriage is coordinated with the Auth IG.
* **Validation and Guidance**: Reference implementations, experiments, implementation
  evidence, and documentation needed to evaluate proposals and help implementers
  adopt agreed transport behavior. Supporting material is maintained in the upstream
  [proposals directory](https://github.com/modelcontextprotocol/transports-wg/tree/main/proposals).
  The WG contributes transport scenarios and requirements to the Conformance Testing
  project, whose maintainers own the conformance suite.
* **Cross-Cutting Coordination**: Transport implications of work owned by other MCP
  groups, without taking ownership of their application-layer features.
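To make the first and third items concrete, here is a minimal sketch that separates
framing (a binding concern) from request association (a message-flow concern shared by
bindings). It assumes JSON-RPC 2.0 messages carried as newline-delimited JSON over a byte
stream. The names `encode_frame`, `FrameDecoder`, and `PendingRequests` are hypothetical
and do not come from any MCP SDK.

```python
import json
from typing import Any


def encode_frame(message: dict[str, Any]) -> bytes:
    """Binding concern (hypothetical helper): one message per newline-terminated line."""
    # json.dumps escapes newlines inside strings, so the only raw newline is the delimiter.
    return json.dumps(message, separators=(",", ":")).encode("utf-8") + b"\n"


class FrameDecoder:
    """Binding concern (hypothetical helper): rebuild messages from arbitrary chunks."""

    def __init__(self) -> None:
        self._buffer = b""

    def feed(self, chunk: bytes) -> list[dict[str, Any]]:
        self._buffer += chunk
        # Everything after the last newline is an incomplete frame; keep it buffered.
        *lines, self._buffer = self._buffer.split(b"\n")
        return [json.loads(line) for line in lines if line]


class PendingRequests:
    """Message-flow concern (hypothetical helper): match responses to requests by id."""

    def __init__(self) -> None:
        self._next_id = 1
        self._methods: dict[int, str] = {}

    def request(self, method: str) -> dict[str, Any]:
        request_id = self._next_id
        self._next_id += 1
        self._methods[request_id] = method
        return {"jsonrpc": "2.0", "id": request_id, "method": method}

    def resolve(self, response: dict[str, Any]) -> str:
        # Raises KeyError for an unknown or already-resolved id.
        return self._methods.pop(response["id"])


pending = PendingRequests()
first = pending.request("tools/list")
second = pending.request("resources/list")

# Simulate responses that arrive out of order and split across two reads.
wire = encode_frame({"jsonrpc": "2.0", "id": second["id"], "result": {}})
wire += encode_frame({"jsonrpc": "2.0", "id": first["id"], "result": {}})
decoder = FrameDecoder()
partial = decoder.feed(wire[:10])  # no complete frame yet
matched = [pending.resolve(message) for message in decoder.feed(wire[10:])]
print(matched)
```

Because `PendingRequests` relies only on the message `id`, it would work unchanged over a
binding with different framing or ordering guarantees.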

The upstream [mission statement](https://github.com/modelcontextprotocol/transports-wg#mission)
provides supporting context but cannot expand the scope set by this charter.
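The Transport Security item names Origin validation as a binding-level requirement. The
following is a minimal sketch of one way an HTTP binding might check the `Origin` header,
not a normative rule. The allowlist entries, the function name `origin_allowed`, and the
policy of accepting requests that carry no `Origin` header are all assumptions made for
illustration.

```python
from typing import Optional
from urllib.parse import urlsplit

# Assumption: hypothetical allowlist of (scheme, host, port) tuples.
ALLOWED_ORIGINS = {
    ("http", "localhost", 3000),
    ("https", "app.example.com", 443),
}
DEFAULT_PORTS = {"http": 80, "https": 443}


def origin_allowed(origin: Optional[str]) -> bool:
    """Return True if a request with this Origin header value may proceed."""
    if origin is None:
        # Assumption: an absent header is treated as a non-browser client and accepted.
        return True
    try:
        parts = urlsplit(origin)
        port = parts.port  # raises ValueError for a malformed port
    except ValueError:
        return False
    # A serialized origin has no path, query, fragment, or userinfo; this also
    # rejects the opaque value "null", which parses as a bare path.
    if parts.path or parts.query or parts.fragment or parts.username is not None:
        return False
    if port is None:
        port = DEFAULT_PORTS.get(parts.scheme)
    # Compare the full tuple exactly instead of matching string prefixes.
    return (parts.scheme, parts.hostname, port) in ALLOWED_ORIGINS


print(origin_allowed("https://app.example.com"))
print(origin_allowed("https://app.example.com.evil.test"))
```

Exact tuple comparison rejects lookalike hosts that a prefix or substring check would
accept.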

### Out of Scope

* Application-layer behavior for MCP primitives such as tools, resources, prompts,
  tasks, agents, or events, including application state, application-session meaning,
  task lifecycle, and event or subscription semantics. The WG coordinates where those
  features depend on binding or message-flow behavior.
* Domain-specific extensions and implementation-specific product or business concerns.
* SDK APIs and implementation details unrelated to transports.
* Authorization protocol mechanics, credential and token semantics, application
  identity, and authorization policy. The WG coordinates with the relevant groups on
  how bindings carry agreed authorization data.
* Ownership of the MCP conformance suite. The WG contributes transport requirements
  and scenarios in coordination with its maintainers.

### Related Groups

* **[SDK WG](/community/working-groups/sdk)**: Official SDKs implement transport
  changes; the groups coordinate on feasibility, reference implementations, and
  rollout sequencing.
* **[Tasks and Events WG](/community/working-groups/tasks-events)**: The Tasks and
  Events WG owns Tasks and durable execution; the groups coordinate where these
  depend on multi-round-trip requests, request association, stateless operation, or
  binding behavior. That group also owns event callbacks, subscriptions, and
  application-level delivery semantics; the Transports WG owns binding-specific
  carriage and guarantees.
* **[Auth IG](/community/interest-groups/auth)** and
  **[Security IG](/community/interest-groups/security)**: The groups coordinate on
  credential carriage and transport wire security; authorization mechanics and
  broader security requirements remain with the respective IGs.

## Leadership

The current WG Leads are [Kurtis Van Gent](https://github.com/kurtisvg) and
[Shaun Smith](https://github.com/evalstate).

## Authority & Decision Rights

| Decision Type | Authority Level |
| - | - |
| Meeting logistics & scheduling | WG Leads (autonomous) |
| Proposal prioritization within WG | WG Leads (autonomous) |
| SEP triage & closure (in scope) | WG Leads (autonomous, with documented rationale) |
| Technical design within scope | WG consensus |
| Spec changes (additive) | WG consensus → Core Maintainer approval |
| Spec changes (breaking/fundamental) | WG consensus → Core Maintainer approval + wider review |
| Scope expansion | Core Maintainer approval required |
| WG Member approval | WG Member sponsors |

## Membership

Current WG Members are listed in the upstream
[group membership roster](https://github.com/modelcontextprotocol/transports-wg/blob/main/GOVERNANCE.md#members).

## Operations

The WG meets weekly; the current time and joining details are listed
at [meet.modelcontextprotocol.io](https://meet.modelcontextprotocol.io). Topics are
discussed asynchronously in `#transports-wg` on the
[MCP Discord](https://discord.gg/modelcontextprotocol).

Work follows a problem-first workflow:

1. Create a core problem statement in the
   [working group repository](https://github.com/modelcontextprotocol/transports-wg) to
   align the WG on the problem and its requirements.
2. Work with other interested participants to define a solution.
3. Review and iterate on the solution to address WG feedback.
4. After the WG reaches consensus under its decision-making process, present the
   solution to Core Maintainers as an SEP through the
   [SEP process](/community/sep-guidelines).

## Resources

* [modelcontextprotocol/transports-wg](https://github.com/modelcontextprotocol/transports-wg)
  * [Proposals and decision records](https://github.com/modelcontextprotocol/transports-wg/tree/main/proposals)
  * [Meeting notes](https://github.com/modelcontextprotocol/transports-wg/tree/main/meetings)

## Deliverables & Success Metrics

### Active Work Items

See [open pull requests](https://github.com/modelcontextprotocol/transports-wg/pulls)
and the [`roadmaps/` directory](https://github.com/modelcontextprotocol/transports-wg/tree/main/roadmaps).

### Success Criteria

* Adopted transport-agnostic protocol behavior remains consistent across transports,
  while binding-specific differences are explicit and validated by implementation
  evidence and applicable conformance scenarios.
* Transport changes that affect official SDKs are coordinated with the SDK WG and have
  clear implementation guidance.
* Decisions, proposal status, and supporting rationale remain publicly discoverable in
  or linked from the working group repository.
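The first criterion can be illustrated with a minimal sketch that runs the same scenarios
over two framings and checks that the protocol-level responses agree. The `echo` method,
the length-prefixed framing, and every function name are hypothetical; this is not the
MCP conformance suite.

```python
import json
import struct
from typing import Any

Message = dict[str, Any]


def handle(request: Message) -> Message:
    """Transport-agnostic behavior. Assumption: "echo" is a hypothetical method."""
    if request["method"] == "echo":
        return {"jsonrpc": "2.0", "id": request["id"], "result": request["params"]}
    error = {"code": -32601, "message": "Method not found"}  # JSON-RPC 2.0 error code
    return {"jsonrpc": "2.0", "id": request["id"], "error": error}


def line_encode(message: Message) -> bytes:
    return json.dumps(message).encode("utf-8") + b"\n"


def line_decode(frame: bytes) -> Message:
    return json.loads(frame.rstrip(b"\n"))


def prefixed_encode(message: Message) -> bytes:
    # Assumption: hypothetical framing with a 4-byte big-endian length prefix.
    body = json.dumps(message).encode("utf-8")
    return struct.pack(">I", len(body)) + body


def prefixed_decode(frame: bytes) -> Message:
    (length,) = struct.unpack(">I", frame[:4])
    return json.loads(frame[4 : 4 + length])


BINDINGS = {
    "line": (line_encode, line_decode),
    "prefixed": (prefixed_encode, prefixed_decode),
}


def round_trip(binding: str, request: Message) -> Message:
    """Pass the request and its response through one binding's framing, in memory."""
    encode, decode = BINDINGS[binding]
    response = handle(decode(encode(request)))
    return decode(encode(response))


SCENARIOS = [
    {"jsonrpc": "2.0", "id": 1, "method": "echo", "params": {"text": "a\nb"}},
    {"jsonrpc": "2.0", "id": 2, "method": "unknown"},
]

# The bytes on the wire differ per binding; the decoded responses should not.
consistent = all(
    round_trip("line", scenario) == round_trip("prefixed", scenario)
    for scenario in SCENARIOS
)
print(consistent)
```

Comparing decoded messages rather than raw bytes keeps binding-specific differences out
of the check while still catching a binding that alters protocol-level content.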

## Changelog

| Date | Change |
| - | - |
| 2026-11-06 | The [WG roster](https://github.com/modelcontextprotocol/transports-wg/pull/71) lists Shaun Smith and Kurtis Van Gent as WG Leads. |
| 2026-08-23 | Initial charter |